AI Search Platform | Powered by Claude

AirOps AI Marketing Platform

Turn AI discovery into revenue with answer engine optimization (AEO) strategy, multichannel execution, and agents for marketers.

AirOps helps marketing leaders win AI search through strategy, content systems, and multichannel execution. Powered by Claude and supported by our team of experts, the AirOps platform and its agents help you analyze brand performance, execute strategy across key channels, and stay ahead of the competition.

What you can do

  • Build an AI content program: Measure how your brand shows up in AI search, identify key content gaps, and publish content that closes them.
  • Earn trusted third-party placements: Identify high-impact sites that AI engines trust and secure brand placements on them.
  • Amplify influential voices and channels: Track where creator and social content has the most impact on AI discovery, find new areas for investment, and manage partnerships.
  • Engage key communities: Join discussions on forums, Reddit, and review sites to influence buyer journeys and AI citations.

How to buy AirOps AI Marketing Platform

AirOps AI Marketing Platform is available through the Claude Marketplace. If you have an existing Anthropic commitment, you can apply it toward this purchase. Contact our team to find the right path for your organization.

By purchasing, deploying, accessing, or using this product, you agree to comply with the provider’s terms of service and the terms of any applicable open source software licenses bundled with the product. Providers are responsible for their product descriptions and product content. Anthropic does not warrant that provider content is accurate, complete, or error-free.

Other products

Webflow

Build, manage, and optimize digital experiences and high-performing websites with built-in tools for marketers, designers, developers, and agents.

Factory

Factory helps enterprises continuously build and operate production software through governed autonomous engineering.

Asana

Get people and AI agents working as one team on your most critical work.