Agentic work management platform | Powered by Claude

Asana

Get people and AI agents working as one team on your most critical work

Asana is the operating system for human-agent teams. Enterprises use it to run critical work across people, AI agents, and business systems, from plan to outcome. Claude powers Asana AI Teammates, so agents can reason through multi-step work inside your team’s workflows. Everything runs on the Asana Work Graph, so agents start with your team’s goals, projects, and history.

What you can do

  • Ready-to-go AI Teammates: Start with 30+ prebuilt AI Teammates for marketing, ops, and IT. They learn from your team’s feedback, so each new workflow builds on what they learned in the last one.
  • Human-agent handoffs: Agents do the work and send decisions that need judgment to the person who owns them. When people finish a step, agents pick up the next one.
  • Asana Dash: Surface priorities across meetings, emails, tasks, and conversations, so you know what needs your attention next.
  • AI automations: Build intake, routing, approvals, and status updates in AI Studio, with no code required.
  • Built-in governance: Every agent gets an identity, scoped permissions, spend limits, and an audit trail, so IT, Legal, and Finance have the controls they need to approve its use.
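
To show how handoffs and governance could fit together, here is a minimal sketch of an agent that works through steps in order and stops when a person needs to take over. It is not Asana’s API or implementation: the names (Agent, Step, advance), the scope strings, and the costs are all hypothetical.

```python
from dataclasses import dataclass
from typing import List, Optional, Set, Tuple


# Hypothetical types and names; none of these come from Asana's API.
@dataclass
class Agent:
    identity: str
    scopes: Set[str]      # permissions this agent holds
    spend_limit: int      # assumed unit: cents
    spent: int = 0


@dataclass
class Step:
    name: str
    scope: str            # permission required to run the step
    cost: int             # assumed unit: cents
    owner: str            # person responsible for this step
    needs_judgment: bool = False
    done: bool = False


def advance(agent: Agent, steps: List[Step],
            audit: List[Tuple[str, str, str]]) -> Optional[str]:
    """Run unfinished steps in order. Return the owner of the first step
    that needs judgment, or None if no step is handed off."""
    for step in steps:
        if step.done:
            continue
        if step.needs_judgment:
            # Record the handoff under the agent's identity, then stop.
            audit.append((agent.identity, step.name, "handed off: needs judgment"))
            return step.owner
        if step.scope not in agent.scopes:
            audit.append((agent.identity, step.name, "stopped: out of scope"))
            return None
        if agent.spent + step.cost > agent.spend_limit:
            audit.append((agent.identity, step.name, "stopped: over spend limit"))
            return None
        agent.spent += step.cost
        step.done = True
        audit.append((agent.identity, step.name, "completed"))
    return None


# Hypothetical workflow with one decision that needs a person.
agent = Agent("intake-agent", {"tasks:write"}, spend_limit=100)
steps = [
    Step("draft brief", "tasks:write", 40, "marketing-lead"),
    Step("approve budget", "tasks:write", 0, "budget-owner", needs_judgment=True),
    Step("post status", "tasks:write", 30, "marketing-lead"),
]
audit: List[Tuple[str, str, str]] = []

waiting_on = advance(agent, steps, audit)  # stops at the approval step
steps[1].done = True                       # the person makes the decision
remaining = advance(agent, steps, audit)   # the agent picks up the next step
```

In this sketch the permission and spend checks run before a step is marked done, and completions, handoffs, and stops are logged with the agent’s identity, so the audit trail shows what the agent did and why it stopped.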

How to buy Asana

Asana is available through the Claude Marketplace. If you have an existing Anthropic commitment, you can apply it toward this purchase. Contact our team to find the right path for your organization.

By purchasing, deploying, accessing, or using this product, you agree to comply with the provider’s terms of service and the terms of any applicable open source software licenses bundled with the product. Providers are responsible for their product descriptions and product content. Anthropic does not warrant provider content is accurate, complete, or error-free.
