App-building platform | Powered by Claude

Base44

Teams across an organization can build, ship, and run their own internal apps, no developer required.

Base44 is an app-building platform that sales, HR, finance, operations, and other teams in large organizations use to create and ship custom internal tools on their own, including the frontend, backend, database, and integrations. Claude powers the reasoning inside every Base44 app, so your team can work with its own processes, data, and internal knowledge without handing the work off to a developer. Everything runs on your existing Anthropic credits.

What you can do

  • CRM and pipeline management: Build a sales pipeline that maps to how your team actually works. Reps track deals, log activity, and see forecasts in one place, without adapting to a generic template.
  • Self-service reporting: Give every department a dashboard it can update on its own. Teams connect their own data and build views around the metrics they actually track.
  • HR and people operations: Replace the email chains behind onboarding, performance reviews, and time-off approvals with structured workflows. HR runs the full process in one place, from request to completion.
  • Internal AI assistants: Build AI tools for specific team needs, such as a policy Q&A bot, a pre-call briefer, or a contract generator. Each one works with your own internal data.
  • Legacy system replacement: Rebuild outdated internal tools with a modern interface and up-to-date integrations, without a full development cycle.

How to buy Base44

Base44 is available through the Claude Marketplace. If you have an existing Anthropic commitment, you can apply it toward Base44. Contact our team to find the right path for your organization.

By purchasing, deploying, accessing, or using this product, you agree to comply with the provider’s terms of service and the terms of any applicable open source software licenses bundled with the product. Providers are responsible for their product descriptions and product content. Anthropic does not warrant that provider content is accurate, complete, or error-free.
