Agentic finance & accounting platform | Powered by Claude

BlackLine Systems

Audit-ready AI for every finance and accounting process, from close to cash.

BlackLine is the Agentic Financial Operations Platform for the Office of the CFO. It helps finance and accounting teams connect data, automate complex processes, and orchestrate work across their financial systems. Powered by Verity AI and Claude, BlackLine combines AI with deep financial process expertise and built-in controls to make financial operations more efficient, accurate, and reliable.

What you can do

  • Unify financial data: Connect financial information across enterprise resource planning (ERP) systems and other applications to give AI-powered financial operations a consistent data foundation.
  • Orchestrate financial workflows: Coordinate AI agents, people, and processes across complex financial operations, cutting manual work while finance teams stay in control.
  • Accelerate the financial close: Automate reconciliations, transaction matching, consolidation, and other record-to-report activities to reduce manual effort, resolve exceptions faster, and improve financial accuracy.
  • Optimize invoice-to-cash operations: Streamline collections, cash application, credit and risk management, and dispute resolution to improve working capital, accelerate cash flow, and reduce days sales outstanding (DSO).
  • Govern AI with confidence: Keep AI-driven activity visible, controlled, and accountable through built-in governance and human-in-the-loop processes.
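To make a few of these terms concrete, here is a minimal sketch of transaction matching with human review, along with the common days sales outstanding formula. It is not BlackLine code or the BlackLine API: the names Txn, match_transactions, and days_sales_outstanding, the exact-amount rule, the three-day window, and the sample figures are all hypothetical assumptions chosen for illustration.

```python
from dataclasses import dataclass
from datetime import date


@dataclass(frozen=True)
class Txn:
    """Hypothetical transaction record; amounts in cents avoid float rounding."""
    id: str
    amount_cents: int
    posted: date


def match_transactions(ledger, bank, max_days=3):
    """Auto-match only unambiguous pairs and queue everything else for review.

    Assumed rule (illustrative): same amount, posted within max_days.
    """
    def close(a, b):
        return (a.amount_cents == b.amount_cents
                and abs((a.posted - b.posted).days) <= max_days)

    matches, matched_ids = [], set()
    for entry in ledger:
        candidates = [line for line in bank if close(entry, line)]
        if len(candidates) != 1:
            continue  # no candidate, or several: leave it for a person
        line = candidates[0]
        # The bank line must also fit exactly one ledger entry.
        if sum(close(other, line) for other in ledger) == 1:
            matches.append((entry.id, line.id))
            matched_ids.update((entry.id, line.id))

    # Exceptions: every ledger entry or bank line that was not auto-matched.
    review = [t.id for t in [*ledger, *bank] if t.id not in matched_ids]
    return matches, review


def days_sales_outstanding(receivables, credit_sales, days_in_period):
    """Common DSO formula: receivables / credit sales * days in the period."""
    return receivables * days_in_period / credit_sales


# Hypothetical sample data.
ledger = [Txn("L1", 12000, date(2024, 3, 1)),
          Txn("L2", 5000, date(2024, 3, 2)),
          Txn("L3", 990, date(2024, 3, 5))]
bank = [Txn("B1", 12000, date(2024, 3, 3)),
        Txn("B2", 5000, date(2024, 3, 2)),
        Txn("B3", 5000, date(2024, 3, 4))]

matches, review = match_transactions(ledger, bank)
print(matches)  # [('L1', 'B1')]
print(review)   # ['L2', 'L3', 'B2', 'B3']
print(days_sales_outstanding(450_000, 1_350_000, 90))  # 30.0
```

In this sketch, L2 fits two bank lines, so it goes to the review queue instead of being matched by a guess. Automating only the clear cases is one simple way to reduce manual effort while people keep control of the exceptions.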

How to buy BlackLine Systems

BlackLine Systems is available through the Claude Marketplace. If you have an existing Anthropic commitment, you can apply it to this purchase. Contact our team to find the right path for your organization.

By purchasing, deploying, accessing, or using this product, you agree to comply with the provider’s terms of service and the terms of any applicable open source software licenses bundled with the product. Providers are responsible for their product descriptions and product content. Anthropic does not warrant that provider content is accurate, complete, or error-free.
