Software supply chain security | Powered by Claude

Chainguard

Secure your software supply chain with Chainguard, the trusted source for open source, built for engineers and AI agents.

Chainguard is the trusted source for open source, giving engineers and AI agents hardened, production-ready artifacts. Organizations use Chainguard to prevent AI supply chain attacks, increase engineering velocity while reducing toil, and maintain continuous compliance.

What you can do

Running in Chainguard’s harness, Mythos hunts for exploitable vulnerabilities in a live build of your application. For vulnerabilities that can be reproduced, whether in first-party code or in open source dependencies, Chainguard builds custom remediation recommendations that give teams a path to secure code.

Mythos without Mythos access: Teams get Mythos vulnerability hunting on their own applications without needing direct access to Mythos.

Built for the bugs that live at runtime: The harness tests a running copy of the application rather than static code alone, surfacing logic flaws, injection vulnerabilities, and resource exhaustion bugs that show up only in context.

Isolation by design: Every run happens in its own microVM sandbox built from source on Chainguard OS, with no network egress, no credentials inside, and full audit logging. Customer source code never leaves Chainguard’s isolated environment.

Reproducible findings: Every finding is replayed in a fresh, isolated environment until it reproduces every time, eliminating false positives and security noise.

Fixes written for your code: Custom recommendations across first-party code and open source dependencies give teams a path to secure code, not a list of risks.

Human review on every fix: A Chainguard engineer reviews and approves every fix and report before it reaches a customer.
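
To make the replay and review steps concrete, here is a minimal sketch, assuming a finding ships only if it reproduces in every fresh environment and a person has approved it. It is an illustration, not Chainguard’s implementation: an in-memory SQLite database stands in for the microVM sandbox, a toy SQL injection stands in for a real finding, and the replay count and all names (`Finding`, `fresh_env`, `reproduces`, `ready_to_deliver`, the two lookup handlers) are hypothetical.

```python
import sqlite3
from dataclasses import dataclass
from typing import Callable, Optional

REPLAYS = 5  # Assumption: the real number of replays is not stated.

Handler = Callable[[sqlite3.Connection, str], list]


def fresh_env() -> sqlite3.Connection:
    """Hypothetical stand-in for a clean sandbox: new state on every call."""
    db = sqlite3.connect(":memory:")
    db.execute("CREATE TABLE users (name TEXT)")
    db.executemany("INSERT INTO users VALUES (?)", [("alice",), ("root",)])
    return db


def lookup_vulnerable(db: sqlite3.Connection, name: str) -> list:
    # Toy bug: user input is concatenated directly into the SQL text.
    return db.execute(f"SELECT name FROM users WHERE name = '{name}'").fetchall()


def lookup_fixed(db: sqlite3.Connection, name: str) -> list:
    # Toy fix: the input is bound as a parameter, so it is treated as data.
    return db.execute("SELECT name FROM users WHERE name = ?", (name,)).fetchall()


@dataclass
class Finding:
    """Hypothetical record for one candidate vulnerability."""
    title: str
    payload: str
    approved_by: Optional[str] = None  # Set once a human has reviewed it.


def reproduces(finding: Finding, handler: Handler, replays: int = REPLAYS) -> bool:
    """Return True only if the payload succeeds in every fresh environment."""
    for _ in range(replays):
        db = fresh_env()
        try:
            rows = handler(db, finding.payload)
        finally:
            db.close()
        # A lookup by name should return at most one row; more means a leak.
        if len(rows) <= 1:
            return False
    return True


def ready_to_deliver(finding: Finding, handler: Handler) -> bool:
    """Both gates must pass: reliable reproduction and human approval."""
    return reproduces(finding, handler) and finding.approved_by is not None


if __name__ == "__main__":
    finding = Finding("SQL injection in user lookup", "x' OR '1'='1")
    print(reproduces(finding, lookup_vulnerable))        # True
    print(reproduces(finding, lookup_fixed))             # False
    print(ready_to_deliver(finding, lookup_vulnerable))  # False, not yet approved
```

Rebuilding the environment for each replay keeps leftover state from one attempt from making the next one succeed, and running the same replay against the patched handler doubles as a check that the fix closes the hole.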

How to buy Chainguard

Chainguard is available through Claude Marketplace. If you’re eligible, you can put a portion of your Anthropic commitment toward your purchase. Contact our team to find the right path for your organization.

By purchasing, deploying, accessing, or using this product, you agree to comply with the provider’s terms of service and the terms of any applicable open source software licenses bundled with the product. Providers are responsible for their product descriptions and product content. Anthropic does not warrant provider content is accurate, complete, or error-free.
