AI-native Application Security | Powered by Claude

Checkmarx

Find, prioritize, and fix vulnerabilities faster, with Claude-powered agents built for security and engineering teams.

Checkmarx is an application security platform that security and development teams use to find, prioritize, and fix vulnerabilities before code ships. The platform scans trillions of lines of code each year. Claude powers the reasoning behind Checkmarx Fusion, a hybrid code security engine, and behind Triage Assist and Remediation Assist, the Checkmarx agents for prioritization and fixes.

What you can do

  • Detection: Checkmarx Fusion SAST (static application security testing) combines deterministic scanning with Claude’s reasoning to discover the most comprehensive set of exploitable vulnerabilities.
  • Prioritization: Triage Assist ranks every finding by its real-world risk in your environment, so your team works through a prioritized list of vulnerabilities that attackers can actually exploit.
  • Remediation: Remediation Assist turns a prioritized vulnerability into a fix ready for review, so developers spend less time writing patches from scratch.
  • Unified view: Checkmarx One tracks the status of findings, triage, and remediation, so security and development teams always see the same picture.
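
To picture how these four capabilities fit together, here is a minimal sketch of a detect, triage, remediate flow with one shared status view. It is not Checkmarx code or a Checkmarx API: every name, field, and status below is hypothetical, the risk formula is a made-up stand-in, and the two callables are stubs for where model reasoning might plug in. It also assumes, for simplicity, that the reasoning step only confirms or dismisses what the scanner reports.

```python
from collections import Counter
from dataclasses import dataclass
from enum import Enum
from typing import Callable, Dict, List, Optional


class Status(Enum):
    """Hypothetical lifecycle states for a finding."""
    DETECTED = "detected"
    DISMISSED = "dismissed"
    TRIAGED = "triaged"
    FIX_READY = "fix_ready"


@dataclass
class Finding:
    """Hypothetical scanner result; all fields are assumptions."""
    rule: str
    severity: float        # static score from the deterministic scan
    reachable: bool        # can untrusted input reach the flawed code?
    internet_facing: bool  # context from the deployment environment
    status: Status = Status.DETECTED
    risk: float = 0.0
    patch: Optional[str] = None


def detect(candidates: List[Finding],
           is_exploitable: Callable[[Finding], bool]) -> List[Finding]:
    """Keep candidates the reasoning step confirms; mark the rest dismissed."""
    confirmed = []
    for finding in candidates:
        if is_exploitable(finding):
            confirmed.append(finding)
        else:
            finding.status = Status.DISMISSED
    return confirmed


def triage(findings: List[Finding]) -> List[Finding]:
    """Score each finding in context and return them highest risk first."""
    for finding in findings:
        # Assumption: internet exposure doubles the risk.
        finding.risk = finding.severity * (2.0 if finding.internet_facing else 1.0)
        finding.status = Status.TRIAGED
    return sorted(findings, key=lambda f: f.risk, reverse=True)


def remediate(finding: Finding, propose_fix: Callable[[Finding], str]) -> None:
    """Attach a proposed patch for review; nothing is merged here."""
    finding.patch = propose_fix(finding)
    finding.status = Status.FIX_READY


def unified_view(findings: List[Finding]) -> Dict[str, int]:
    """Count findings per status from the records every stage updates."""
    return dict(Counter(f.status.value for f in findings))


# Illustrative data only.
scan = [
    Finding("path-traversal", 9.0, reachable=True, internet_facing=False),
    Finding("sql-injection", 8.0, reachable=True, internet_facing=True),
    Finding("xss", 6.0, reachable=False, internet_facing=True),
]

# Stubs standing in for model reasoning.
queue = triage(detect(scan, is_exploitable=lambda f: f.reachable))
remediate(queue[0], propose_fix=lambda f: f"draft patch for {f.rule}")

print([f.rule for f in queue])  # ['sql-injection', 'path-traversal']
print(unified_view(scan))
```

In this sketch the SQL injection outranks the path traversal despite its lower static severity, because it sits on an internet-facing service. Each stage updates the same records, so the status counts stay consistent for whoever reads them.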

How to buy Checkmarx

Checkmarx is available through the Claude Marketplace. If you have an existing Anthropic commitment, you can apply it toward Checkmarx. Contact our team to find the right path for your organization.

By purchasing, deploying, accessing, or using this product, you agree to comply with the provider’s terms of service and the terms of any applicable open source software licenses bundled with the product. Providers are responsible for their product descriptions and product content. Anthropic does not warrant provider content is accurate, complete, or error-free.

Other products

Chainguard

Secure your software supply chain with Chainguard, the trusted source for open source, built for engineers and AI agents.

CrowdStrike® Charlotte AI™

Accelerate outcomes with autonomous intelligence fueled by world-class expertise.

Cyera

Trust everything your AI can see and do. Secure your agents from the data layer up.