Analytical Database | Powered by Claude

ClickHouse Cloud

AI applications and real-time analytics, fully managed, with sub-second query performance at any scale.

ClickHouse Cloud is a fully managed analytical database that data engineers, developers, and AI agents use to query millions of rows per second. Claude powers ClickHouse Agents, a feature built into ClickHouse Cloud that lets you query and explore your ClickHouse data through conversation, without writing SQL or orchestration logic yourself. The agent interprets your intent, plans the steps, calls the tools you’ve configured, and returns the results.
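
The flow of interpreting a question, planning steps, calling configured tools, and returning results can be pictured as a simple plan-then-execute loop. This is a minimal sketch, not how ClickHouse Agents is implemented. Every name in it (Step, run_agent, demo_plan, fake_run_sql, the run_sql tool, the orders table) is hypothetical, a keyword check stands in for the model, and the tool returns a made-up stub row.

```python
from dataclasses import dataclass
from typing import Any, Callable


@dataclass
class Step:
    """Hypothetical plan step: which tool to call and with what input."""
    tool: str
    argument: str


def run_agent(
    question: str,
    plan: Callable[[str], list[Step]],
    tools: dict[str, Callable[[str], Any]],
) -> list[Any]:
    """Plan steps for a question, run each one, and collect the results."""
    results = []
    for step in plan(question):
        # Only tools the user configured may be called.
        if step.tool not in tools:
            raise ValueError(f"tool not configured: {step.tool}")
        results.append(tools[step.tool](step.argument))
    return results


def demo_plan(question: str) -> list[Step]:
    """Assumption: a keyword match stands in for the model's planning."""
    if "orders" in question.lower():
        return [Step("run_sql", "SELECT count() FROM orders")]
    return []


def fake_run_sql(sql: str) -> list[dict]:
    """Hypothetical tool: ignores the SQL and returns a fixed stub row."""
    return [{"count()": 3}]


print(run_agent("How many orders do we have?", demo_plan, {"run_sql": fake_run_sql}))
```

Passing the tools in as a dictionary keeps the agent limited to what you configured: a planned step that names any other tool raises an error instead of running.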

What you can do

  • Real-Time Analytics: Ingest millions of rows per second and handle highly concurrent workloads without compromising query speed.
  • Agentic Analytics: Ask questions in natural language, get answers, charts, and artifacts from live data, and ship agents your whole team can use with ClickHouse Agents.
  • Observability: Find the cause of slow requests, failed workflows, and poor AI responses. Give developers, SREs, and their agents the evidence to resolve incidents and improve application behavior. Keep full-fidelity telemetry affordable to retain and fast to query.
  • Build agents without code: Write instructions, add skills, and connect tools with MCP. Share agents with your team under your Cloud permissions. Other AI agents can query the same data through ClickHouse’s MCP server.
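
For the observability case, finding slow requests often starts with a latency percentile query. The following is a minimal sketch that sends one through ClickHouse’s HTTP interface, assuming HTTPS on port 8443. The request_logs table, its columns (endpoint, duration_ms, timestamp), and the helper names build_request and slowest_endpoints are hypothetical; adapt them to your own schema.

```python
import json
import urllib.parse
import urllib.request

# Assumption: a hypothetical request_logs(endpoint, duration_ms, timestamp) table.
# {minutes:UInt32} is a query parameter, filled from param_minutes in the URL.
SLOW_ENDPOINTS_SQL = """
SELECT endpoint, quantile(0.95)(duration_ms) AS p95_ms, count() AS requests
FROM request_logs
WHERE timestamp >= now() - toIntervalMinute({minutes:UInt32})
GROUP BY endpoint
ORDER BY p95_ms DESC
LIMIT 10
FORMAT JSONEachRow
"""


def build_request(host: str, user: str, password: str, minutes: int) -> urllib.request.Request:
    """Hypothetical helper: build a POST request with the SQL as its body."""
    params = urllib.parse.urlencode({"param_minutes": minutes})
    return urllib.request.Request(
        f"https://{host}:8443/?{params}",  # assumption: HTTPS on port 8443
        data=SLOW_ENDPOINTS_SQL.encode("utf-8"),
        headers={"X-ClickHouse-User": user, "X-ClickHouse-Key": password},
        method="POST",
    )


def slowest_endpoints(host: str, user: str, password: str, minutes: int = 15) -> list[dict]:
    """Hypothetical helper: run the query and parse one JSON object per line."""
    request = build_request(host, user, password, minutes)
    with urllib.request.urlopen(request, timeout=30) as response:
        lines = response.read().decode("utf-8").splitlines()
    return [json.loads(line) for line in lines if line]
```

Calling slowest_endpoints with your service’s hostname and credentials would return up to ten endpoints ranked by approximate 95th-percentile latency. Passing the time window as a query parameter keeps user input out of the SQL text.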

How to link your billing in ClickHouse Cloud

ClickHouse Cloud supports linked billing (beta). If Anthropic bills your Claude Platform organization directly, you can link that organization in ClickHouse Cloud. Anthropic then bills you for your Claude usage in ClickHouse Cloud, either against an existing Anthropic commitment or on a pay-as-you-go basis. Some credits can’t be applied to this usage. Any ClickHouse Cloud subscription charges are billed separately.

By purchasing, deploying, accessing, or using this product, you agree to comply with the provider’s terms of service and the terms of any applicable open source software licenses bundled with the product. Providers are responsible for their product descriptions and product content. Anthropic does not warrant provider content is accurate, complete, or error-free.
