Code review platform | Powered by Claude

CodeRabbit

Turn AI-generated code into production-ready software with CodeRabbit's collaborative platform for engineering teams.

CodeRabbit is the collaborative AI platform for software engineering teams that need to understand, validate, and trust AI-generated code at scale. Claude powers CodeRabbit's context engine and review harness, which work directly inside your Git environment, IDE, Slack, and ticketing tools and are grounded in your own codebase and team conventions.

What you can do

  • Understand agent-generated changes. Get semantic diffs, logic diagrams, and visual walkthroughs so your team can comprehend what AI shipped.
  • Catch critical bugs before production. Run the most thorough, agent-agnostic AI code review on every PR to surface issues that others miss.
  • Build shared team context. Persistent records of decisions, conventions, and past PR intent keep every engineer and agent aligned across sessions and codebases.
  • Bring code intelligence into your workflow. Get codebase insight in Slack for planning, review, ticket triage, and incident response, without switching tools.
  • Set consistent quality standards. Custom pre-merge checks and code guidelines automatically enforce your team's bar for both human-written and agent-written code.

How to buy CodeRabbit

CodeRabbit is available through the Claude Marketplace. If you have an existing Anthropic commitment, you can apply it to this purchase. Contact our team to find the right path for your organization.

By purchasing, deploying, accessing, or using this product, you agree to comply with the provider’s terms of service and the terms of any applicable open source software licenses bundled with the product. Providers are responsible for their product descriptions and product content. Anthropic does not warrant provider content is accurate, complete, or error-free.

Related products

Factory

Factory helps enterprises continuously build and operate production software through governed autonomous engineering.

Augment

The agent platform for engineering orgs, with expert agents at every stage of the lifecycle.

Base44

Teams within an organization can build, ship, and run their own internal apps, no developer required.