Software factory platform | Powered by Claude

Cosmos by Harness

Your software factory: from ticket to production, with agents working autonomously and humans in the loop.

Cosmos by Harness is a software factory that takes engineering work from ticket to production. Agents wake on events (such as a ticket being assigned or a pull request being opened), do the work, and bring in your engineers only at the checkpoints you set. Claude powers the agents, which are grounded in your own codebase, tickets, and software delivery knowledge.
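To make the event-and-checkpoint flow concrete, here is a minimal sketch, assuming each event type maps to an ordered list of steps and that work pauses before any step marked as a checkpoint. It is not the Cosmos API: the names `Event`, `PLAYBOOKS`, and `run`, the event kinds, and the step names are all hypothetical.

```python
from dataclasses import dataclass


@dataclass(frozen=True)
class Event:
    """Hypothetical trigger that wakes an agent."""
    kind: str     # e.g. "ticket_assigned" (assumed name)
    subject: str  # the ticket or pull request the event refers to


# Assumed mapping from event kind to ordered steps (illustrative only).
PLAYBOOKS = {
    "ticket_assigned": ["plan", "write_code", "write_tests", "open_pr"],
    "pr_opened": ["review"],
}


def run(event, checkpoints, approved=frozenset()):
    """Hypothetical runner. Returns (completed_steps, step_awaiting_human)."""
    done = []
    for step in PLAYBOOKS.get(event.kind, []):
        # Pause before a checkpoint step that no engineer has approved yet.
        if step in checkpoints and step not in approved:
            return done, step
        done.append(step)  # a real agent would perform the step here
    return done, None  # finished with nothing waiting on a person


# Example: an engineer must sign off before the pull request is opened.
completed, waiting_on = run(Event("ticket_assigned", "example-ticket"), {"open_pr"})
```

In this sketch the checkpoints are plain data passed in by the team, so moving a human review earlier or later changes the configuration rather than the agent logic.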

What you can do

  • Ticket to pull request. Assign a ticket or report a bug, and agents plan the change, write the code and tests, and open a pull request.
  • Review that follows through. Every pull request gets a substantive first-pass review. When a reviewer comments or a check fails, an agent fixes it on the same pull request.
  • Pull request to production. A reviewed pull request is ready for Harness agents to test, secure, and deploy under the policies, checks, and approvals you already have.
  • Findings back to fixes. When a vulnerability, failed test, or regression turns up after code ships, Cosmos prepares a correction and verifies it against the required checks.
  • Human in the loop. You decide what agents may change, which checks must pass, and where a person approves.
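The three human-in-the-loop controls (what agents may change, which checks must pass, and where a person approves) can be sketched as a simple gate. This is an illustration under assumptions, not the Cosmos or Harness policy format: `Policy`, `decide`, the glob patterns, the check names, and the returned decision labels are all hypothetical.

```python
from dataclasses import dataclass
from fnmatch import fnmatchcase


@dataclass(frozen=True)
class Policy:
    """Hypothetical policy holding the three controls a team might set."""
    editable: tuple             # glob patterns agents may change
    required_checks: frozenset  # checks that must pass
    needs_approval: tuple       # glob patterns that require a person


def matches(path, patterns):
    # Note: with fnmatch, "*" also matches "/", so "src/*" covers subfolders.
    return any(fnmatchcase(path, pattern) for pattern in patterns)


def decide(policy, changed_files, check_results, approved):
    """Return an assumed decision label for an agent's pull request."""
    if not all(matches(f, policy.editable) for f in changed_files):
        return "reject"  # touched a file outside the allowed scope
    # A check with no recorded result is treated as not passing.
    if not all(check_results.get(c, False) for c in policy.required_checks):
        return "fix"  # send back to an agent on the same pull request
    sensitive = any(matches(f, policy.needs_approval) for f in changed_files)
    if sensitive and not approved:
        return "await_approval"  # checkpoint for a person
    return "proceed"


# Example policy with hypothetical paths and check names.
policy = Policy(
    editable=("src/*", "tests/*"),
    required_checks=frozenset({"tests", "security_scan"}),
    needs_approval=("src/auth/*",),
)
```

Evaluating scope first, checks second, and approval last means a person is asked to look only at changes that are already in bounds and passing.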

How to link your billing in Cosmos by Harness

Cosmos by Harness supports linked billing (beta). If Anthropic bills your Claude Platform organization directly, you can link that organization in Cosmos by Harness. Anthropic then bills you for your Claude usage in Cosmos, and you can either draw on an existing Anthropic commitment or pay as you go. Some credits can’t be applied to this usage. Any subscription that Cosmos by Harness charges is billed separately.

By purchasing, deploying, accessing, or using this product, you agree to comply with the provider’s terms of service and the terms of any applicable open source software licenses bundled with the product. Providers are responsible for their product descriptions and product content. Anthropic does not warrant provider content is accurate, complete, or error-free.

Other products

Factory

Factory helps enterprises continuously build and operate production software through governed autonomous engineering.

Augment

The agent platform for engineering orgs, with expert agents on every stage of the lifecycle.

Base44

Teams in organizations can build, ship, and run their own internal apps, no developer required.