AI-native Cybersecurity Platform | Powered by Claude

CrowdStrike® Charlotte AI™

Accelerate outcomes with autonomous intelligence fueled by world-class expertise.

Charlotte AI is CrowdStrike's agentic security analyst, delivering agentic capabilities across the Falcon platform. SOC teams, threat hunters, and IT admins use it to automate workflows across the security lifecycle and orchestrate response actions across their security stack. It combines turnkey CrowdStrike agents, AgentWorks for custom agent development, and Agentic SOAR for cross-platform orchestration and natural language interaction. Powered by Claude, Charlotte AI brings advanced reasoning to complex investigations, pairing autonomous intelligence with the battle-tested judgment of an experienced responder. Every answer stays grounded in your own telemetry, detections, and security policies.

What you can do

Build custom agents with AgentWorks
Charlotte AI AgentWorks lets any team quickly build, test, deploy, and manage trusted security agents. Using natural language, defenders can set goals, define data, and control agent behavior without writing code.

Automate triage with battleground intelligence
Charlotte AI gets smarter with every threat stopped. Trained on the decisions of elite analysts, it triages detections, filters out false positives, and surfaces only what matters.

Accelerate investigations with human-agent collaboration
Charlotte AI supercharges investigations, fusing analyst expertise with autonomous reasoning in a dynamic canvas. Guide investigations in real time: inject context, set priorities, and drive sharper, faster analysis.

Orchestrate your agentic security workforce
Charlotte Agentic SOAR combines the precision of security automation with the adaptability of agentic reasoning. Structured logic ensures consistency and control, while mission-ready agents think, decide, and act in real time, delivering agility when it matters most.
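
One way to picture this division of labor is an agent that proposes a response while fixed rules decide whether it runs. The minimal sketch below illustrates that general pattern only, not Charlotte Agentic SOAR's API or internals. Every name, field, action, and threshold in it is hypothetical, and a simple stub stands in for the reasoning agent.

```python
from dataclasses import dataclass
from typing import Callable


# Hypothetical data model, for illustration only (not a CrowdStrike schema).
@dataclass(frozen=True)
class Detection:
    host: str
    severity: int  # assumed scale: 1 (low) to 10 (high)
    critical_asset: bool


@dataclass(frozen=True)
class Proposal:
    action: str
    confidence: float  # assumed scale: 0.0 to 1.0


# Hypothetical policy values that make up the structured logic.
ALLOWED_ACTIONS = {"close", "open_ticket", "isolate_host"}
MIN_CONFIDENCE = 0.8


def orchestrate(detection: Detection, agent: Callable[[Detection], Proposal]) -> str:
    """Ask the agent for a proposal, then apply fixed rules to pick the outcome."""
    proposal = agent(detection)
    # Actions outside the allowlist and low-confidence proposals go to a human.
    if proposal.action not in ALLOWED_ACTIONS or proposal.confidence < MIN_CONFIDENCE:
        return "escalate_to_analyst"
    # Isolating a critical asset always requires sign-off.
    if proposal.action == "isolate_host" and detection.critical_asset:
        return "request_approval"
    return proposal.action


def stub_agent(detection: Detection) -> Proposal:
    """Hypothetical stand-in for a reasoning agent; it looks only at severity."""
    if detection.severity >= 8:
        return Proposal("isolate_host", 0.9)
    if detection.severity <= 2:
        return Proposal("close", 0.95)
    return Proposal("open_ticket", 0.6)


print(orchestrate(Detection("laptop-17", 9, False), stub_agent))  # isolate_host
print(orchestrate(Detection("db-01", 9, True), stub_agent))       # request_approval
print(orchestrate(Detection("laptop-22", 5, False), stub_agent))  # escalate_to_analyst
```

Because the rules sit outside the agent in this sketch, the agent can be swapped or improved without changing which actions are allowed to run.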

How to buy CrowdStrike® Charlotte AI™

CrowdStrike® Charlotte AI™ is available through the Claude Marketplace. If you have an existing Anthropic commitment, you can apply it here. Contact our team to find the right path for your organization.

By purchasing, deploying, accessing, or using this product, you agree to comply with the provider’s terms of service and the terms of any applicable open source software licenses bundled with the product. Providers are responsible for their product descriptions and product content. Anthropic does not warrant provider content is accurate, complete, or error-free.
