AI Security Platform | Powered by Claude

Cyera

Trust everything your AI can see and do. Secure your agents from the data layer up.

Cyera is building the trust layer for enterprise AI transformation, which teams use to control exactly what data their AI can reach and to govern what happens next. Cyera Agent Guardian establishes an active control layer across Claude environments, securing data at rest, in motion, and in use with continuous visibility, governance, and control at every interaction point. It runs against your own repositories, prompts, and workstations, so protection is grounded in your organization's own data and access.

What you can do

  • Enable Safe AI Adoption at Scale: Let development and business teams innovate quickly by replacing the friction of restrictive blocks with a comprehensive runtime safety net.
  • Eliminate the Visibility Blind Spot: Maintain a continuous, real-time inventory of all sanctioned and shadow agents, mapping their dependencies, tools, and data connections.
  • Stop Agents from Executing Destructive Actions: Intercept out-of-policy commands, unapproved database modifications, and unauthorized external transfers at execution, before they can cause harm.
  • Govern with High-Precision Data Context: Anchor Agent Guardian in the data itself, using industry-leading classification so autonomous systems operate strictly within their authorized business boundaries.
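
To show how an agent inventory, execution-time interception, and data classification could fit together, here is a minimal sketch of a generic pre-execution policy check. It is not Cyera's API or implementation: every name (Agent, Action, evaluate, guarded_run), label, and host is hypothetical, and the rule that any non-SELECT statement needs approval is an assumed policy.

```python
from dataclasses import dataclass
from typing import Callable, Dict, FrozenSet, Tuple


# All names and rules here are hypothetical, not Cyera's API.
@dataclass(frozen=True)
class Agent:
    allowed_labels: FrozenSet[str]  # data classifications the agent may touch
    allowed_hosts: FrozenSet[str]   # approved destinations for transfers


@dataclass(frozen=True)
class Action:
    agent: str
    data_label: str        # assumed to come from an upstream classifier
    sql: str = ""          # database statement, if any
    destination: str = ""  # external host, if data leaves the environment
    approved: bool = False


def evaluate(action: Action, inventory: Dict[str, Agent]) -> Tuple[bool, str]:
    """Return (allowed, reason) without executing anything."""
    agent = inventory.get(action.agent)
    if agent is None:
        # Agents missing from the inventory are treated as shadow agents.
        return False, "unregistered agent"
    if action.data_label not in agent.allowed_labels:
        return False, "data outside authorized boundary"
    # Assumed policy: statements not starting with SELECT need approval.
    words = action.sql.split()
    if words and words[0].upper() != "SELECT" and not action.approved:
        return False, "unapproved database modification"
    if action.destination and action.destination not in agent.allowed_hosts:
        return False, "unauthorized external transfer"
    return True, "allowed"


def guarded_run(action: Action, inventory: Dict[str, Agent],
                execute: Callable[[Action], str]) -> str:
    """Call execute only when the policy check passes."""
    allowed, reason = evaluate(action, inventory)
    return execute(action) if allowed else "blocked: " + reason


# Hypothetical inventory containing one sanctioned agent.
inventory = {
    "report-bot": Agent(frozenset({"internal"}), frozenset({"bi.example.com"})),
}
drop = Action("report-bot", "internal", sql="DROP TABLE orders")
print(guarded_run(drop, inventory, lambda a: "executed"))
# blocked: unapproved database modification
```

Each rule is an allowlist (known agents, labels, statement types, and hosts), so anything unrecognized is denied before it runs. Checking only the first SQL keyword is a simplification; a real control would need to parse the full statement.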

How to buy Cyera

Cyera is available through the Claude Marketplace. If you have an existing Anthropic commitment, you can apply it here. Contact our team to find the right path for your organization.

By purchasing, deploying, accessing, or using this product, you agree to comply with the provider’s terms of service and the terms of any applicable open source software licenses bundled with the product. Providers are responsible for their product descriptions and product content. Anthropic does not warrant provider content is accurate, complete, or error-free.

Other products

Chainguard

Secure your software supply chain with Chainguard, the trusted source for open source, built for engineers and AI agents.

Checkmarx

Find, prioritize, and fix vulnerabilities faster, with Claude-powered agents built for security and engineering teams.

CrowdStrike® Charlotte AI™

Accelerate outcomes with autonomous intelligence fueled by world-class expertise.