AI Observability | Powered by Claude

Datadog Agent Observability

Ship and run production-grade AI agents with confidence across your entire app stack.

Datadog is an autonomous observability and security platform used by engineering and security teams to monitor applications, infrastructure, agents, and models in one place. Datadog provides out-of-the-box Anthropic and Claude Agent SDK integrations that automatically capture traces and performance telemetry, making Claude-powered agents easier to monitor and optimize. Everything runs in your Datadog environment, where your metrics, traces, logs, and other telemetry already live.
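
To illustrate what automatic trace capture can look like, here is a minimal sketch, assuming an integration wraps each model call and records its latency, token usage, and errors. It is not Datadog's implementation or API. The names `Span`, `SPANS`, `instrument`, and `call_model`, along with the shape of the response dictionary, are hypothetical.

```python
import functools
import time
from dataclasses import dataclass
from typing import List, Optional


@dataclass
class Span:
    """Hypothetical telemetry record; not Datadog's schema."""
    name: str
    duration_ms: float = 0.0
    input_tokens: int = 0
    output_tokens: int = 0
    error: Optional[str] = None


# Assumption: an in-memory list stands in for a telemetry backend.
SPANS: List[Span] = []


def instrument(name):
    """Hypothetical decorator that records one span per call."""
    def decorator(fn):
        @functools.wraps(fn)
        def wrapper(*args, **kwargs):
            span = Span(name=name)
            start = time.perf_counter()
            try:
                response = fn(*args, **kwargs)
                # Assumption: the response is a dict with a "usage" entry.
                usage = response.get("usage", {})
                span.input_tokens = usage.get("input_tokens", 0)
                span.output_tokens = usage.get("output_tokens", 0)
                return response
            except Exception as exc:
                span.error = type(exc).__name__
                raise  # the caller still sees the original exception
            finally:
                # Runs on success and on failure, so every call is recorded.
                span.duration_ms = (time.perf_counter() - start) * 1000
                SPANS.append(span)
        return wrapper
    return decorator


@instrument("model.call")
def call_model(prompt):
    """Hypothetical stub that counts words as a stand-in for tokens."""
    if not prompt:
        raise ValueError("empty prompt")
    usage = {"input_tokens": len(prompt.split()), "output_tokens": 1}
    return {"text": "ok", "usage": usage}


call_model("summarize this incident")
try:
    call_model("")
except ValueError:
    pass

print([(s.input_tokens, s.error) for s in SPANS])
# [(3, None), (0, 'ValueError')]
```

Because the wrapper returns the original response and re-raises exceptions, the agent's behavior is unchanged while both successful and failed calls produce telemetry.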

What you can do

  • Keep AI systems reliable without adding another silo: Bring AI builders onto the same platform that SRE and DevOps teams already use.
  • Ship reliable AI agents faster: Build, validate, and benchmark prompts, models, and configurations with structured experiments and evaluation datasets generated from production traces.
  • Operate agents confidently in production: Trace every workflow step and monitor output quality, latency, token usage, and errors to catch regressions, detect drift, and control costs.
  • Resolve issues with full-stack context: Correlate agent telemetry with application performance monitoring (APM), logs, infrastructure, and real user monitoring (RUM) data to pinpoint problems across prompts, models, tool calls, and downstream dependencies.
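
The benchmarking, monitoring, and correlation ideas in the list above can be sketched as a comparison between a baseline configuration and a candidate, followed by a log lookup on a shared trace ID. This is a minimal sketch, assuming per-run metrics are already collected. The `Run` record, the helper functions, the 10% tolerance, and all sample values are hypothetical and do not reflect Datadog's API or detection logic.

```python
from dataclasses import dataclass
from statistics import mean


@dataclass(frozen=True)
class Run:
    """Hypothetical per-run metrics for one agent execution."""
    trace_id: str
    latency_ms: float
    tokens: int
    quality: float  # assumption: evaluation score from 0 to 1, higher is better
    failed: bool


def summarize(runs):
    """Average each metric over a non-empty list of runs."""
    return {
        "latency_ms": mean(r.latency_ms for r in runs),
        "tokens": mean(r.tokens for r in runs),
        "error_rate": sum(r.failed for r in runs) / len(runs),
        "quality": mean(r.quality for r in runs),
    }


def find_regressions(baseline, candidate, tolerance=0.10):
    """Return metrics that worsened by more than the assumed relative tolerance."""
    base, cand = summarize(baseline), summarize(candidate)
    # Lower is better for these three metrics.
    flagged = [
        metric
        for metric in ("latency_ms", "tokens", "error_rate")
        if cand[metric] > base[metric] * (1 + tolerance)
    ]
    # Higher is better for quality.
    if cand["quality"] < base["quality"] * (1 - tolerance):
        flagged.append("quality")
    return flagged


def logs_for_failures(runs, logs):
    """Join failed runs to log entries that share their trace ID."""
    failed_ids = {r.trace_id for r in runs if r.failed}
    return [entry for entry in logs if entry["trace_id"] in failed_ids]


# Made-up sample values, for illustration only.
baseline = [Run("a1", 800, 500, 0.90, False), Run("a2", 1000, 600, 0.80, False)]
candidate = [Run("b1", 950, 900, 0.88, False), Run("b2", 970, 850, 0.80, True)]
logs = [
    {"trace_id": "b1", "message": "tool call succeeded"},
    {"trace_id": "b2", "message": "downstream dependency timed out"},
]

print(find_regressions(baseline, candidate))  # ['tokens', 'error_rate']
print([e["message"] for e in logs_for_failures(candidate, logs)])
# ['downstream dependency timed out']
```

With a relative tolerance, any failure is flagged when the baseline error rate is zero. A production check would likely use larger samples and per-metric thresholds.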

How to buy Datadog Agent Observability

Datadog Agent Observability is available through the Claude Marketplace. If you have an existing Anthropic commitment, you can apply it to this purchase. Contact our team to find the right path for your organization.

By purchasing, deploying, accessing, or using this product, you agree to comply with the provider’s terms of service and the terms of any applicable open source software licenses bundled with the product. Providers are responsible for their product descriptions and product content. Anthropic does not warrant that provider content is accurate, complete, or error-free.
