Social engineering defense platform | Powered by Claude

Doppel

Use an agentic social engineering defense platform to stop phishing against your people and AI agents before it becomes a breach.

Doppel is the agentic platform for Social Engineering Defense, protecting people, AI agents, and brands from multi-channel phishing, impersonation, and fraud. Digital Risk Protection dismantles attacker infrastructure, Email Security defends the inbox, and Human Risk Management hardens the people and agents attackers target.

All three share one Superintelligence Layer, so a threat seen by any one of them strengthens the defenses of all three and breaks the social engineering attack chain before phishing becomes a breach. Claude powers Doppel’s self-healing architecture, so your security stack gets stronger with every decision. Attacks are getting more sophisticated, and your defenses should too.

What you can do

  • Digital Risk Protection: See attacks forming, map attacker infrastructure across channels, and dismantle it at the source.
  • Email Security: Defend the inbox with self-healing email security that catches and takes down sophisticated threats while keeping business moving.
  • Human Risk Management: Harden the people, AI agents, and workflows attackers target by turning threats into red-team simulations, training, and risk modeling.
  • Threat Intelligence: Link isolated signals into a single campaign for a full picture of attacks targeting your business, and use that intelligence to strengthen your defenses.
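
To give a feel for what linking isolated signals into a single campaign can mean, here is a minimal sketch, assuming two signals belong together whenever they share an indicator such as a domain or phone number. It groups them with a generic union-find structure. This is an illustration, not Doppel’s method or API: the Signal type, the link_campaigns helper, the shared-indicator rule, and the sample data are all hypothetical.

```python
from collections import defaultdict
from dataclasses import dataclass


@dataclass(frozen=True)
class Signal:
    """Hypothetical record of one observation on one channel."""
    id: str
    channel: str
    indicators: frozenset


def link_campaigns(signals):
    """Hypothetical helper: group signal ids that are connected, directly
    or transitively, by a shared indicator (an assumed linking rule)."""
    parent = {s.id: s.id for s in signals}

    def find(x):
        # Walk to the group's root, shortening the path along the way.
        while parent[x] != x:
            parent[x] = parent[parent[x]]
            x = parent[x]
        return x

    first_seen = {}  # indicator -> id of the first signal that carried it
    for s in signals:
        for indicator in s.indicators:
            if indicator in first_seen:
                # Shared indicator: merge the two groups.
                parent[find(s.id)] = find(first_seen[indicator])
            else:
                first_seen[indicator] = s.id

    groups = defaultdict(list)
    for s in signals:
        groups[find(s.id)].append(s.id)
    # Sort so the result does not depend on iteration order.
    return sorted(sorted(ids) for ids in groups.values())


# Made-up sample data for illustration only.
signals = [
    Signal("email-1", "email", frozenset({"domain:login.example", "ip:192.0.2.10"})),
    Signal("sms-1", "sms", frozenset({"domain:login.example", "phone:555-0100"})),
    Signal("voice-1", "voice", frozenset({"phone:555-0100"})),
    Signal("social-1", "social", frozenset({"handle:unrelated"})),
]

campaigns = link_campaigns(signals)
print(campaigns)  # [['email-1', 'sms-1', 'voice-1'], ['social-1']]
```

The email and the voice call share nothing directly, yet they land in the same group because the text message connects them. A real system would likely need to discount very common indicators, such as a shared hosting address, to avoid merging unrelated activity.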

How to buy Doppel

Doppel is available through Claude Marketplace. If you’re eligible, you can put a portion of your Anthropic commitment toward your purchase. Contact our team to find the right path for your organization.

By purchasing, deploying, accessing, or using this product, you agree to comply with the provider’s terms of service and the terms of any applicable open source software licenses bundled with the product. Providers are responsible for their product descriptions and product content. Anthropic does not warrant provider content is accurate, complete, or error-free.
