Autonomous software engineering platform | Powered by Claude

Factory

Factory helps enterprises continuously build and operate production software through governed autonomous engineering.

Factory's Claude-powered agents, called Droids, understand codebases and execute work across planning, coding, review, testing, documentation, incident response, and more. They operate across the terminal, IDE, web, desktop, and CI/CD, using context from repositories and connected tools.

What you can do

  • Ship end-to-end work: Delegate features and fixes all the way through to a tested implementation
  • Automate the SDLC: Cover the software development lifecycle from planning and coding to review, incidents, and more
  • Maintain control: Use approvals, policies, and audit trails
  • Connect your tools: Jira, Notion, Slack, GitHub, and more
  • Deploy anywhere: Locally, in the cloud, in CI/CD, and more

How to buy Factory

Factory is available through the Claude Marketplace. If you have an existing Anthropic commitment, you can apply it toward Factory. Contact our team to find the right path for your organization.

By purchasing, deploying, accessing, or using this product, you agree to comply with the provider’s terms of service and the terms of any applicable open source software licenses bundled with the product. Providers are responsible for their product descriptions and product content. Anthropic does not warrant that provider content is accurate, complete, or error-free.

Related products

Augment

The agent platform for engineering orgs, with expert agents at every stage of the lifecycle.

Base44

Teams within an organization can build, ship, and run their own internal apps, with no developer required.

CodeRabbit

Turn AI-generated code into production-ready software with CodeRabbit's collaborative platform for engineering teams.