Generative media platform | Powered by Claude

fal

Generate, edit, and transform images, videos, audio, and 3D assets with fal Agent, your AI creative partner.

fal is a generative media platform for creating and scaling AI image, video, audio, and 3D applications. fal Agent is a creative agent built on this platform and powered by Claude, with access to leading generative media models through fal’s API. Teams describe what they need in natural language, and fal Agent turns their briefs into finished content by orchestrating multi-step workflows that generate, edit, and refine creative assets.

What you can do

  • Generate creative assets: Create images, videos, audio, and 3D content using leading generative models.
  • Edit and refine assets: Transform existing media with relighting, camera control, object removal, style transfer, and more.
  • Build creative workflows: Automate multi-step creative tasks with reusable skills, from initial concepts to finished assets.
  • Organize and reuse assets: Reference existing images, videos, and other assets from your library to maintain consistency across projects.
  • Create with natural language: Describe your creative goals and let fal Agent select models, coordinate generation, and iterate on results.

How to buy fal

fal is available through the Claude Marketplace. If you have an existing Anthropic commitment, you can apply it toward your fal purchase. Contact our team to find the right path for your organization.

By purchasing, deploying, accessing, or using this product, you agree to comply with the provider’s terms of service and the terms of any applicable open source software licenses bundled with the product. Providers are responsible for their product descriptions and product content. Anthropic does not warrant that provider content is accurate, complete, or error-free.
