Visual communication platform | Powered by Claude

Gamma

Turn ideas or existing content into polished presentations, documents, websites, and more in minutes.

Gamma is an AI content creation platform for visual communication at scale. Describe what you want to communicate, and Gamma’s proprietary AI storytelling engine creates content that looks professionally designed, stays on brand, and is ready to share. Because Gamma connects natively to Claude, teams can go from a conversation to a client-ready deck in a single workflow.

What you can do

  • Dramatically reduce presentation prep time: Describe your topic or connect your source material, and Gamma handles the structure, layout, imagery, and copy.
  • Stay on brand at scale: Brand kits, workspace templates, and smart layouts keep every deck and doc consistent across your entire organization.
  • Go beyond slides: Build websites, one-pagers, proposals, reports, and social content in the same platform.
  • Put Gamma in your workflows: Generate content programmatically with the Gamma API, or use the Gamma connector to create directly from Claude, so you can research, analyze, and design without switching tools.

How to buy Gamma

Gamma is available through the Claude Marketplace. If you have an existing Anthropic commitment, you can apply it toward your Gamma purchase. Contact our team to find the right purchasing path for your organization.

By purchasing, deploying, accessing, or using this product, you agree to comply with the provider’s terms of service and the terms of any applicable open source software licenses bundled with the product. Providers are responsible for their product descriptions and product content. Anthropic does not warrant provider content is accurate, complete, or error-free.

Related products

Asana

Get people and AI agents working as one team on your most critical work.

Glean

Turn company context into answers and action with Glean Assistant and Glean Agents.

monday

Plan, run, and deliver every team’s work, with AI and agents that drive business results.