The DevSecOps platform that delivers speed and control | Powered by Claude

GitLab

Ship faster with agentic AI across your software lifecycle, with enterprise control built in.

GitLab is a unified DevSecOps platform that development, security, and platform teams use to plan, build, secure, and ship software. GitLab Duo Agent Platform lets teams orchestrate Claude-powered AI agents across the full lifecycle, while GitLab Orbit grounds those agents in your repository data, dependencies, and current project context so their actions stay accurate. Everything runs inside your GitLab environment, against your code and under your controls.

What you can do

  • Ship faster without sacrificing quality. Get AI assistance across the full software development lifecycle (SDLC), from planning through deployment. Turn work items into merge requests in minutes, get inline code reviews at scale, and diagnose and fix failed pipelines so you can ship with confidence.
  • Keep agents grounded in your context. GitLab Orbit maps your code, work items, pipelines, and deployments, so agents act on real lifecycle context instead of guesswork, which means less rework.
  • Review changes with more context. AI support on merge requests and code review helps teams catch issues earlier, before release.
  • Track every agent action. Each action carries an identity, a policy path, and an audit record, so platform and security teams can see, attribute, and control what agents do.
  • Work in the tools your teams already use. Connect GitLab with Claude-powered agents so developers stay productive without leaving their existing workflow.

How to buy GitLab

GitLab is available through the Claude Marketplace. If you have an existing Anthropic commitment, you can apply it toward this purchase. Contact our team to find the right path for your organization.

By purchasing, deploying, accessing, or using this product, you agree to comply with the provider’s terms of service and the terms of any applicable open source software licenses bundled with the product. Providers are responsible for their product descriptions and product content. Anthropic does not warrant provider content is accurate, complete, or error-free.

Related products

Factory

Factory helps enterprises continuously build and operate production software through governed autonomous engineering.

Augment

The agent platform for engineering organizations, with expert agents at every stage of the lifecycle.

Base44

Teams within an organization can build, ship, and run their own internal apps, no developer required.