Context platform for enterprise AI | Powered by Claude

Glean

Turn company context into answers and action with Glean Assistant and Glean Agents.

Glean is the context platform for enterprise AI. It connects company knowledge, people, decisions, and workflows across systems, giving employees and AI agents the context they need to get work done.

With Claude models, Glean Assistant helps employees find answers and make decisions using company knowledge. Glean Agents draw on the same knowledge to complete multi-step tasks and take action across connected apps. Glean respects existing source permissions, so information stays within the access boundaries your organization has set.
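To illustrate what respecting source permissions can mean in practice, here is a minimal sketch of permission-filtered retrieval. It assumes each indexed document carries the access list of the system it came from, and it uses simple keyword overlap as a stand-in for real ranking. The `Document` type, the `retrieve` function, the group names, and the sample data are all hypothetical; this is not Glean's API or implementation.

```python
from dataclasses import dataclass


@dataclass(frozen=True)
class Document:
    """Hypothetical indexed document (not a Glean type)."""
    doc_id: str
    text: str
    allowed: frozenset  # assumed: groups copied from the source system's access list


def retrieve(query, user_groups, index):
    """Return matching documents the user may see, best match first."""
    terms = set(query.lower().split())
    # Filter by permission first, so restricted content is never ranked or returned.
    visible = [doc for doc in index if doc.allowed & user_groups]
    # Stand-in relevance score: number of query terms found in the document.
    scored = [(len(terms & set(doc.text.lower().split())), doc) for doc in visible]
    scored.sort(key=lambda pair: pair[0], reverse=True)
    return [doc for score, doc in scored if score > 0]


# Made-up sample data for illustration only.
index = [
    Document("wiki-1", "pricing overview for sales", frozenset({"all-staff"})),
    Document("hr-7", "salary and pricing bands", frozenset({"hr"})),
]

results = retrieve("pricing", {"all-staff"}, index)
print([doc.doc_id for doc in results])  # ['wiki-1']
```

Both sample documents match the query, but only the one the user can already open is returned. Filtering before any text reaches a model keeps restricted content out of the answer entirely.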

What you can do

  • Ground AI in company context: Glean’s Enterprise Graph connects company knowledge with the people, projects, and decisions behind it, helping Claude understand how work gets done.
  • Find answers and make decisions: Glean Assistant brings together information from connected systems to help employees answer questions and make informed decisions.
  • Complete work with agents: Build or use Glean Agents that pair Claude’s reasoning with company context to complete multi-step tasks across connected apps.
  • Get the right model for each task: Glean Model Hub provides access to Claude models. Glean Intelligence matches tasks to models based on performance and cost, while giving teams visibility into AI usage.
  • Keep AI within guardrails: Glean enforces existing source permissions, and Glean Protect adds sensitive-content detection and AI security controls.
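Matching tasks to models by performance and cost, as mentioned in the list above, can be pictured with a minimal sketch. It assumes one simple policy: pick the cheapest model that meets a task's quality threshold, and count each choice for usage visibility. The `ModelOption` type, the `route` function, the model names, and all scores and costs are hypothetical placeholders, not how Glean Intelligence is known to work.

```python
from collections import Counter
from dataclasses import dataclass


@dataclass(frozen=True)
class ModelOption:
    """Hypothetical model entry; all values are placeholders."""
    name: str
    quality: float  # assumed performance score between 0 and 1
    cost: float     # assumed relative cost per request


def route(min_quality, options, usage):
    """Pick the cheapest model that meets min_quality and record the choice."""
    eligible = [m for m in options if m.quality >= min_quality]
    if eligible:
        chosen = min(eligible, key=lambda m: m.cost)
    else:
        # Assumed fallback: if nothing qualifies, use the highest-quality model.
        chosen = max(options, key=lambda m: m.quality)
    usage[chosen.name] += 1  # per-model request count for usage reporting
    return chosen


options = [
    ModelOption("small", quality=0.70, cost=1.0),
    ModelOption("medium", quality=0.85, cost=4.0),
    ModelOption("large", quality=0.95, cost=15.0),
]
usage = Counter()

print(route(0.60, options, usage).name)  # small
print(route(0.90, options, usage).name)  # large
```

Under this policy, routine tasks go to the least expensive model, and only tasks with a higher quality threshold pay for a stronger one.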

How to buy Glean

Glean is available through the Claude Marketplace. If you have an existing Anthropic commitment, you can apply it toward your Glean purchase. Contact our team to find the right path for your organization.

By purchasing, deploying, accessing, or using this product, you agree to comply with the provider’s terms of service and the terms of any applicable open source software licenses bundled with the product. Providers are responsible for their product descriptions and product content. Anthropic does not warrant that provider content is accurate, complete, or error-free.
