AI Coding Platform | Powered by Claude

Grok Build

Build your AI software factory with the platform trusted by the world’s most demanding engineering organizations.

Grok Build is an AI coding platform designed for teams and agents to build software together. Plan in shared projects, scale with cloud agents, and ship securely to production.

What you can do

  • The right tool for the job: Each request is routed to the best model for the task at hand, balancing intelligence and cost.
  • Works where you already work, integrates with the tools you already use: Use it from desktop, mobile, Slack, and the issue tracker your team already lives in. If it’s in your toolchain, Grok Build can use it.
  • A multi-agent, multi-teammate workspace: The Projects feature gives engineers, PMs, and designers one shared space and context for building side by side with agents.
  • Ship large projects in less time with cloud agents: Cloud agents scale to the size of your work, planning and clearing your backlog in parallel. With VMs for Mac, Windows, and Linux, they can work on any app or take on any migration.
  • Deploy secure code, every time: Review agents check every change for vulnerabilities and suggest fixes before anything reaches production.
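
To make the idea of balancing intelligence and cost concrete, here is a minimal sketch of one way a router could work: pick the cheapest model that is capable enough for the request. This is not a description of how Grok Build routes requests. The model names, capability tiers, cost figures, and the route function are all hypothetical.

```python
from dataclasses import dataclass


@dataclass(frozen=True)
class Model:
    name: str
    capability: int  # assumption: a higher tier handles harder tasks
    cost: float      # assumption: relative cost per request


# Hypothetical catalog; names and numbers are illustrative only.
CATALOG = [
    Model("small", capability=1, cost=1.0),
    Model("medium", capability=2, cost=4.0),
    Model("large", capability=3, cost=15.0),
]


def route(required: int, catalog: list[Model]) -> Model:
    """Hypothetical router: return the cheapest model that meets the required tier."""
    capable = [m for m in catalog if m.capability >= required]
    if capable:
        return min(capable, key=lambda m: m.cost)
    # No model meets the bar, so fall back to the most capable one.
    return max(catalog, key=lambda m: m.capability)


print(route(2, CATALOG).name)  # prints "medium"
```

In this sketch, capability acts as a threshold and cost breaks the tie, so easy requests avoid paying for the largest model. How a request's required tier is estimated is left open.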

How to buy Grok Build

Grok Build is available through Claude Marketplace. If you’re eligible, you can put a portion of your Anthropic commitment toward your purchase. Contact our team to find the right path for your organization.

By purchasing, deploying, accessing, or using this product, you agree to comply with the provider’s terms of service and the terms of any applicable open source software licenses bundled with the product. Providers are responsible for their product descriptions and product content. Anthropic does not warrant that provider content is accurate, complete, or error-free.

Other products

Factory

Factory helps enterprises continuously build and operate production software through governed autonomous engineering.

Base44

Base44 lets teams within an organization build, ship, and run their own internal apps, no developer required.

CodeRabbit

Turn AI-generated code into production-ready software with CodeRabbit's collaborative platform for engineering teams.