AI agent platform | Powered by Claude

Gumloop

Build, share, optimize, and control AI agents across your company.

Gumloop lets anyone at a company build and use agents to automate their work. Teams can choose Claude as the model their agents run on, and they can share agents, skills, and knowledge across the company. IT controls which models agents use, what data they can access, what actions they can take, and how much they can spend.

What you can do

  • Build agents together: Build, test, and publish agents collaboratively, then improve them with shared knowledge and skills.
  • Always on and proactive: Run agents in the cloud, either on a schedule or in response to events in your apps. Bring agents into team chats and channels.
  • Self-improvement: Agents review their own runs and improve how they work. Score runs against the standards you set.
  • Artifacts: Turn agent output into versioned files, live dashboards, and interactive tools.
  • Stay in control: Manage access, approved tools, models, data movement, and spend across the company.

How to link your billing in Gumloop

Gumloop supports linked billing (beta). If Anthropic bills your Claude Platform organization directly, you can link that organization in Gumloop. Anthropic then bills you for your Claude usage in Gumloop, and you can either use an existing Anthropic commitment or pay as you go. Some credits can’t be used. Any subscription Gumloop charges is billed separately.

By purchasing, deploying, accessing, or using this product, you agree to comply with the provider’s terms of service and the terms of any applicable open source software licenses bundled with the product. Providers are responsible for their product descriptions and product content. Anthropic does not warrant that provider content is accurate, complete, or error-free.
