Legal AI platform | Powered by Claude
Harvey
Research, draft, and review legal work faster, with agents built for lawyers.
Harvey is the operating system for legal and professional services. Global law firms and Fortune 500 enterprises use it for contract analysis, due diligence, compliance, and litigation. Powered by Claude, Harvey lets your team handle complex legal workflows with purpose-built AI. Everything stays grounded in your firm's documents, precedents, and trusted legal sources.
What you can do
- Drafting: Ask Harvey for a first draft of any legal document: a contract, brief, memo, or filing. It draws from your precedents and adapts to the matter, so lawyers start from a working draft instead of a blank page.
- Document analysis: Upload contracts, filings, or case materials and ask questions across thousands of documents at once. Harvey reads all of them, answers your questions, and shows exactly where in the documents it found support for each answer.
- Legal research: Search across 500+ legal sources in 60+ jurisdictions and get a clear answer with citations your team can verify.
- Contract review: Run any agreement against your playbook and get a redline in minutes. You see which terms to push on before you get to the negotiating table.
- Workflow automation: Set up agents to handle multi-step tasks such as due diligence reports, disclosure reviews, and regulatory filings. Your team handles the judgment calls; Harvey handles the rest.
How to buy Harvey
Harvey is available through the Claude Marketplace. If you have an existing Anthropic commitment, you can apply it to this purchase. Contact our team to find the right path for your organization.
By purchasing, deploying, accessing, or using this product, you agree to comply with the provider’s terms of service and the terms of any applicable open source software licenses bundled with the product. Providers are responsible for their product descriptions and product content. Anthropic does not warrant that provider content is accurate, complete, or error-free.



