Financial services AI platform | Powered by Claude

Hebbia

Make every deal and investment decision with everything your firm knows.

Hebbia is a financial services AI platform that banking, investing, and advisory teams use to conduct research, run diligence, and build the work they deliver. Claude powers Hebbia's analysis, so your team can work through large volumes of documents and data quickly and carefully. Everything stays grounded in your firm's own data, documents, and knowledge.

What you can do

  • Knowledge graph: Connect your structured and unstructured data, including CRM, portfolio, financials, filings, and documents. Hebbia has the largest set of financial data integrations on the market.
  • Research, diligence, and analysis: Extract information, analyze it, and run multi-step agents across thousands of documents and sources at once. Use it for company and market research, deal diligence, and deep analysis, and get a clear, sourced answer back.
  • Work product: Generate first drafts of pitches, memos, models, reports, and decks that follow your team's format and use your prior work.
  • Sources and audit: Every answer traces to its exact source, so the work holds up in front of clients and committees.
  • Deployment: Hebbia's AI Strategy team helps your firm roll out AI and manage the change, so people adopt it and keep using it.

How to buy Hebbia

Hebbia is available through the Claude Marketplace. If you have an existing Anthropic commitment, you can apply it toward Hebbia. Contact our team to find the right path for your organization.

By purchasing, deploying, accessing, or using this product, you agree to comply with the provider’s terms of service and the terms of any applicable open source software licenses bundled with the product. Providers are responsible for their product descriptions and product content. Anthropic does not warrant provider content is accurate, complete, or error-free.
