AI creative production platform | Powered by Claude

Higgsfield AI

Turn creative briefs into videos, images, and ads for creators and marketing teams.

Higgsfield is an AI creative production platform for marketing teams, agencies, and filmmakers. You can turn an idea into a film or campaign in one place, generating and refining the visuals as you go. Higgsfield Supercomputer, powered by Claude, helps you work through creative decisions and put your ideas into production.

What you can do

  • Generate videos and images: Work with leading generative video and image models in one workspace.
  • Create directly from Claude: Connect Higgsfield MCP to Claude to develop ideas and generate images, videos, and voiceovers in the same conversation.
  • Create campaign content: Turn a product image or URL into video ads and social content. Make variations for different audiences and channels.
  • Create as one team: Keep work organized in shared projects, with clear roles and pooled credits. Track credit usage by project, model, and team member so you can see where your budget goes.
  • Scale your production: Meet growing content demand with dedicated GPU capacity, so your team can produce more ads and creative variations across campaigns.

How to buy Higgsfield AI

Higgsfield AI is available through the Claude Marketplace. If you have an existing Anthropic commitment, you can apply it toward this purchase. Contact our team to find the right purchasing path for your organization.

By purchasing, deploying, accessing, or using this product, you agree to comply with the provider’s terms of service and the terms of any applicable open source software licenses bundled with the product. Providers are responsible for their product descriptions and product content. Anthropic does not warrant provider content is accurate, complete, or error-free.

Other products

fal

Generate, edit, and transform images, videos, audio, and 3D assets with fal Agent, your AI creative partner.

Runway

Generate, edit, and scale any video or image you want with Runway Agent.

Factory

Factory helps enterprises continuously build and operate production software through governed autonomous engineering.