Agentic Engineering Platform | Powered by Claude

Kilo by Anaconda

Plan, write, debug, and review code across Kilo Desktop, VS Code, JetBrains, and the CLI.

Kilo by Anaconda is an AI coding agent that developers and engineering teams use to plan, write, debug, and review code. Teams run Kilo with Claude models to handle multi-step changes, refactors, and pull request reviews. The agent's work stays grounded in your own codebase, environments, and approved models.

What you can do

  • One agent across your workflow: Work in VS Code, JetBrains, the CLI, or Kilo Desktop, and your sessions and context follow you. Describe a task once instead of re-explaining it in every tool.
  • Code, analyze, and build with AI: Write code with an agent, run notebooks, and manage conda environments in one app, with access to 19,000 vetted packages.
  • Governance built in: Your organization sets model allowlists, regions, and team budgets once, and SSO, OIDC, and SCIM are already set up. Developers can use approved models without filing a request.
  • Audit and cost control: See what the agent changed and why, and track spend by team.

How to link your billing in Kilo by Anaconda

Kilo by Anaconda supports linked billing (beta). If Anthropic bills your Claude Platform organization directly, you can link that organization in Kilo by Anaconda. Anthropic then bills you for your Claude usage in Kilo by Anaconda, and you can either use an existing Anthropic commitment or pay as you go. Some credits can’t be used with linked billing. Any subscription fee that Kilo by Anaconda charges is billed separately.

By purchasing, deploying, accessing, or using this product, you agree to comply with the provider’s terms of service and the terms of any applicable open source software licenses bundled with the product. Providers are responsible for their product descriptions and product content. Anthropic does not warrant that provider content is accurate, complete, or error-free.

Other products

Factory

Factory helps enterprises continuously build and operate production software through governed autonomous engineering.

Augment

The agent platform for engineering organizations, with expert agents at every stage of the lifecycle.

Base44

Teams can build, ship, and run their organization's own internal apps, with no developer required.