Legal work platform | Powered by Claude

Legora

Run matters end to end, across jurisdictions and languages.

Use Legora aOS™, the agentic operating system for legal work, to run entire matters end to end, across jurisdictions and languages and through every stage of the work.

What you can do

  • Legal research: Search across regulatory sources and case law, and get findings organized by jurisdiction.
  • Contract review: Identify deviations from standard terms and get a prioritized list of issues to address.
  • Due diligence: Review transaction documents at volume and flag what needs a closer look.
  • Drafting: Generate first drafts of agreements and memos that reflect your firm's own conventions.

How to buy Legora

Legora is available through the Claude Marketplace. If you have an existing Anthropic commitment, you can apply it toward your Legora purchase. Contact our team to find the right path for your organization.

By purchasing, deploying, accessing, or using this product, you agree to comply with the provider’s terms of service and the terms of any applicable open source software licenses bundled with the product. Providers are responsible for their product descriptions and product content. Anthropic does not warrant provider content is accurate, complete, or error-free.
