Product development system | Powered by Claude

Linear

The product development system for teams and agents.

Linear is the product development system where engineering, product, and design teams plan and build software together. With Claude in Linear Agent, teams can build with context drawn from their issues, projects, documents, and connected tools.

What you can do

  • Move from issue to implementation. Start coding work from well-defined issues, then review the resulting changes.
  • Find answers quickly. Ask questions about ongoing work and get answers grounded in your team’s workspace.
  • Turn conversations into work. Create issues, organize projects, and update plans without leaving the discussion.
  • Keep everyone informed. Summarize progress, surface blockers, and draft project updates so teammates can see what needs attention.
  • Reduce routine coordination. Automate recurring workflows, from reviewing incoming issues to preparing weekly updates.

How to link your billing in Linear

Linear supports linked billing (beta). If Anthropic bills your Claude Platform organization directly, you can link that organization in Linear. Anthropic then bills you for your Claude usage in Linear, and you can draw on an existing Anthropic commitment or pay as you go. Some credits can’t be applied to this usage. Any subscription fee that Linear charges is billed separately.

By purchasing, deploying, accessing, or using this product, you agree to comply with the provider’s terms of service and the terms of any applicable open source software licenses bundled with the product. Providers are responsible for their product descriptions and product content. Anthropic does not warrant provider content is accurate, complete, or error-free.

Other products

Asana

Get people and AI agents working as one team on your most critical work.

Gamma

Turn ideas or existing content into polished presentations, documents, websites, and more in minutes.

Glean

Turn company context into answers and action with Glean Assistant and Glean Agents.