App-building platform | Powered by Claude

Lovable

Lovable empowers anyone to build, manage, and run apps or websites.

Lovable is a software creation platform for building full-stack apps and websites through conversation. Describe what you want to make, and Lovable builds it and iterates with you as your technical partner. Claude brings reasoning to Lovable's chat mode, where users plan projects before building them. Now that Lovable connects natively to Claude.ai, you can go from idea to deployed app, ideating, building, and shipping in one motion.

What you can do

  • Start creating instantly: Just describe what you want to build in plain language. Lovable handles the setup, the architecture, and the code so you can focus on your vision.
  • Build from inspiration: See an app or website you love? Take a screenshot and upload it. Lovable builds something inspired by it, which you can then tailor to your preferences.
  • Get a production-ready backend that scales: Lovable automatically sets up scalable databases, secure login, file uploads, and live updates for you. Add AI features like chat, image generation, and text analysis in minutes.
  • Build internal tools: Lovable lets anyone in the workplace build their own internal tools, landing pages, experiments, and campaigns, without waiting for technical resources or competing with existing product priorities.

How to buy Lovable

Lovable is available through the Claude Marketplace. If you have an existing Anthropic commitment, you can apply it toward this purchase. Contact our team to find the right path for your organization.

By purchasing, deploying, accessing, or using this product, you agree to comply with the provider’s terms of service and the terms of any applicable open source software licenses bundled with the product. Providers are responsible for their product descriptions and product content. Anthropic does not warrant provider content is accurate, complete, or error-free.

Other products

Factory

Factory helps enterprises continuously build and operate production software through governed autonomous engineering.

Augment

The agent platform for engineering orgs, with expert agents on every stage of the lifecycle.

Base44

Teams within an organization can build, ship, and run their own internal apps, with no developer required.