Enterprise App Building | Powered by Claude

Major

Build dashboards, automate workflows, and run agents on your company’s data, all governed by IT.

Major is a governed platform where anyone at your company can build, ship, and run internal apps, workflows, and AI agents. Operations, finance, and go-to-market teams use it to build their own tools while IT stays in control. Claude powers Major’s builder and agents, which work with your company’s data, its documents, and the systems you already use.

What you can do

  • See your business in one place: Describe a dashboard and Major builds it, pulling live data from your databases and SaaS tools into one shareable view.
  • Hand off repetitive work: Turn manual processes into workflows and agents that run on a schedule and work the same way every time.
  • Build the tools your team needs: Chat your way to internal apps like trackers, portals, and approval flows, without waiting on engineering.
  • Use the systems you already have: Connect your CRM, chat tools, data warehouse, databases, and other tools, with credentials kept server-side.
  • Stay governed by IT: Role-based access, per-tool permissions, single sign-on (SSO), and SCIM user provisioning give IT control over what gets built and who uses it.

How to link your billing in Major

Major supports linked billing (beta). If Anthropic bills your Claude Platform organization directly, you can link that organization in Major. Anthropic then bills you for your Claude usage in Major, and you can draw on an existing Anthropic commitment or pay as you go. Some credits can’t be applied to this usage. Any subscription Major charges is billed separately.

By purchasing, deploying, accessing, or using this product, you agree to comply with the provider’s terms of service and the terms of any applicable open source software licenses bundled with the product. Providers are responsible for their product descriptions and product content. Anthropic does not warrant that provider content is accurate, complete, or error-free.

Other products

Factory

Factory helps enterprises continuously build and operate production software through governed autonomous engineering.

Augment

The agent platform for engineering organizations, with expert agents at every stage of the software lifecycle.

Base44

With Base44, teams can build, ship, and run their own internal apps, no developer required.