Self-Updating Documentation Platform | Powered by Claude

Mintlify

Give customers and their AI agents accurate answers from documentation that updates itself.

Mintlify is a knowledge platform that companies use to create and share documentation and internal knowledge with customers, internal teams, and AI agents. Claude powers Mintlify's assistant and agent, so readers get clear answers and your docs keep up as your product changes. Every answer and update stays grounded in your own docs and API specs.
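To make "grounded in your own docs" concrete, here is a minimal sketch of the general idea: select only passages that exist in your docs and keep each passage paired with its source page. It uses simple keyword overlap as a stand-in technique and is not how Mintlify retrieves content. The page paths, page text, stopword list, and function names are all hypothetical.

```python
import re

# Hypothetical doc pages (path -> text), invented for illustration.
PAGES = {
    "/auth/api-keys": "Create an API key in settings. Rotate keys every 90 days.",
    "/billing/invoices": "Invoices are emailed monthly to the billing contact.",
}

# Assumed list of common words to ignore when matching.
STOPWORDS = {"a", "an", "the", "how", "do", "i", "in", "to", "is", "are", "what"}


def tokens(text):
    """Return the set of lowercase words in text, minus stopwords."""
    return set(re.findall(r"[a-z0-9]+", text.lower())) - STOPWORDS


def grounded_context(question, pages):
    """Hypothetical helper: return matching pages, best match first, with sources."""
    query = tokens(question)
    # Score each page by how many query words it shares.
    scored = [(len(query & tokens(text)), path) for path, text in pages.items()]
    # Pages with no overlap are dropped, so unrelated questions get no context.
    return [
        {"source": path, "text": pages[path]}
        for score, path in sorted(scored, reverse=True)
        if score > 0
    ]


hits = grounded_context("How do I rotate an API key?", PAGES)
print([hit["source"] for hit in hits])  # ['/auth/api-keys']
```

Keeping the source path next to each passage is what lets an answer link back to its page, and an empty result is a signal to say the docs don't cover the question rather than guess.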

What you can do

  • Automatic docs updates: Mintlify's always-on agent connects to your code and the context around it, drafts doc updates when something changes, and opens a pull request for your review.
  • Assistant answers: Readers can ask the Mintlify Assistant questions about your docs and get answers that link to the pages behind them.
  • Docs drafting: Describe what you need, and the agent writes or edits pages in your team's style, then opens a pull request for review.
  • Docs in Claude: Every Mintlify site comes with a Model Context Protocol (MCP) server, so your users can search your docs from Claude while they work.
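For the "Docs in Claude" item, a minimal sketch of the kind of messages an MCP client sends to a docs server. MCP uses JSON-RPC 2.0, with tools/list to discover tools and tools/call to invoke one. The rpc helper is hypothetical; the real tool names and input schemas come from the server's tools/list response. The sketch only builds the messages and leaves out the initialize handshake and the transport.

```python
import itertools
import json

_ids = itertools.count(1)  # each JSON-RPC request gets its own id


def rpc(method, params=None):
    """Hypothetical helper: serialize one JSON-RPC 2.0 request."""
    message = {"jsonrpc": "2.0", "id": next(_ids), "method": method}
    if params is not None:
        message["params"] = params
    return json.dumps(message)


# Ask the server which tools it exposes.
list_request = rpc("tools/list")

# Call a search tool. Fill in the tool name and argument name
# from the tools/list response.
search_request = rpc(
    "tools/call",
    {"name": "<tool name>", "arguments": {"<argument name>": "rotate an API key"}},
)

print(list_request)
print(search_request)
```

In practice the client (here, Claude) handles this exchange, so users ask in plain language rather than writing these requests themselves.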

How to link your billing in Mintlify

Mintlify supports linked billing (beta). If Anthropic bills your Claude Platform organization directly, you can link that organization in Mintlify. Anthropic then bills you for your Claude usage in Mintlify, and you can draw on an existing Anthropic commitment or pay as you go. Some credits can’t be applied to this usage. Any subscription fee Mintlify charges is billed separately.

By purchasing, deploying, accessing, or using this product, you agree to comply with the provider’s terms of service and the terms of any applicable open source software licenses bundled with the product. Providers are responsible for their product descriptions and product content. Anthropic does not warrant provider content is accurate, complete, or error-free.
