AI Workspace | Powered by Claude

monday

Plan, run, and deliver every team’s work, with AI and agents that drive business results.

monday is the AI workspace for getting big things done, used by project management office (PMO), IT, marketing, finance, and operations teams across the enterprise. Powered by Claude models, monday’s agents run right where your work lives, so they already know your projects, owners, and deadlines. Everything runs on your own docs, boards, meetings, and data, and you decide what AI can access, sign off on, and spend.

What you can do

  • Run an unlimited workforce for any job. Ready-made or custom agents join your team and start working right away. Assign them work and review it as you would with any teammate.
  • Get a personal assistant for every task. Sidekick knows what you’re working on and helps you get it done.
  • Build any business app in minutes. monday vibe turns your ideas into live, working apps on your data.
  • Turn meetings into action. AI Notetaker captures every meeting as notes and action items your team and agents can follow up on.
  • Automate any process, end to end. Build an AI workflow from a simple description and decide where people step in, so you scale with full control.

How to buy monday

monday is available through the Claude Marketplace. If you have an existing Anthropic commitment, you can apply it toward this purchase. Contact our team to find the right path for your organization.

By purchasing, deploying, accessing, or using this product, you agree to comply with the provider’s terms of service and the terms of any applicable open source software licenses bundled with the product. Providers are responsible for their product descriptions and product content. Anthropic does not warrant that provider content is accurate, complete, or error-free.

Other products

Asana

Get people and AI agents working as one team on your most critical work.

Gamma

Turn ideas or existing content into polished presentations, documents, websites, and more in minutes.

Glean

Turn company context into answers and action with Glean Assistant and Glean Agents.