Deployment platform | Powered by Claude

Netlify Enterprise

Build your apps with Claude and bring them to life on Netlify, a unified, secure platform for building and deploying apps.

Let your team build what they need with Claude, from internal tools to customer-facing apps, and then deploy it to Netlify, a flexible platform you can oversee. With everything teams need to build, iterate on, and deploy apps in one place, you can go from prototype to production and beyond.

What you can do

  • Deploy from Claude to production: Ship apps, sites, and agents straight from Claude Code or Claude artifacts to a global edge network, with a preview URL for every change.
  • Give every team a secure, governed platform: Use SSO, role-based access, audit logs, and enterprise-grade security so AI-built projects meet the same bar as everything else you ship.
  • Add backend capabilities without managing infrastructure: Serverless functions, edge functions, forms, identity, and data storage come built in, so Claude-generated apps work end to end on day one.
  • Scale with enterprise support and SLAs: Get dedicated support, uptime guarantees, and expert onboarding as your teams move from prototype to production at scale.
  • Connect to the tools you already use: Netlify integrates with GitHub, GitLab, major CMS, commerce, and data platforms, and the Netlify MCP server, so Claude can build, deploy, and manage sites inside your existing workflows.
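
To give a sense of what adding a backend without managing infrastructure can look like, here is a minimal sketch of a serverless function. It assumes Netlify's function format in which the default export receives a standard Request and returns a Response, and an exported config object sets the route. The file name, the /api/greet path, the name query parameter, and the buildGreeting helper are hypothetical.

```typescript
// Hypothetical file: netlify/functions/greet.mts

// Hypothetical helper: reads the "name" query parameter from a URL and
// builds the JSON payload, falling back to "world" if it is missing or empty.
export function buildGreeting(url: string): { message: string } {
  const name = new URL(url).searchParams.get("name") || "world";
  return { message: `Hello, ${name}` };
}

// Assumed function format: the default export takes a standard Request
// and returns a standard Response.
export default async (req: Request): Promise<Response> => {
  return new Response(JSON.stringify(buildGreeting(req.url)), {
    headers: { "content-type": "application/json" },
  });
};

// Hypothetical route at which the function is served.
export const config = { path: "/api/greet" };
```

Keeping the logic in a plain helper makes it easy to test on its own before deploying, and the handler itself relies only on web-standard types.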

How to buy Netlify Enterprise

Netlify Enterprise is available through the Claude Marketplace. If you have an existing Anthropic commitment, you can apply it to this purchase. Contact our team to find the right path for your organization.

By purchasing, deploying, accessing, or using this product, you agree to comply with the provider’s terms of service and the terms of any applicable open source software licenses bundled with the product. Providers are responsible for their product descriptions and product content. Anthropic does not warrant that provider content is accurate, complete, or error-free.
