Agent Cloud Platform | Powered by Claude

Niteshift

Increase your product velocity with the cloud development stack built for every coding agent.

Niteshift is a cloud agent platform that helps fast-moving, AI-native teams increase their product velocity. Claude and the Claude Code harness power Niteshift’s platform, so we can focus on providing a reliable cloud dev environment that removes bottlenecks for your agents. Every change is grounded in a fully verifiable system so that you can merge with confidence.

What you can do

  • Trust Your Agent’s Output: Get a verified change with a live preview, a video walkthrough, and passing CI checks so that you can trust what your agents produce.
  • Automate Routine Work: Set up automations once for bug fixes, feature requests, and performance optimizations, and remove that routine work from your engineering backlog.
  • Multi-Agent Orchestration: Give agents a goal and have them spin up multiple dev environments to support experimentation at scale or sub-agent delegation.
  • Development for All: Set up Niteshift once, and the dev environment is standardized for your whole team. Any change or optimization to it immediately benefits every team member, technical or not.

How to link your billing in Niteshift

Niteshift supports linked billing (beta). If Anthropic bills your Claude Platform organization directly, you can link that organization in Niteshift. Anthropic then bills you for your Claude usage in Niteshift, and you can draw on an existing Anthropic commitment or pay as you go. Some credits can’t be used. Any subscription Niteshift charges is billed separately.

By purchasing, deploying, accessing, or using this product, you agree to comply with the provider’s terms of service and the terms of any applicable open source software licenses bundled with the product. Providers are responsible for their product descriptions and product content. Anthropic does not warrant that provider content is accurate, complete, or error-free.

Other products

Factory

Factory helps enterprises continuously build and operate production software through governed autonomous engineering.

Augment

The agent platform for engineering orgs, with expert agents at every stage of the lifecycle.

Base44

Teams within an organization can build, ship, and run their own internal apps, no developer required.