AI analytics platform | Powered by Claude

Omni Analytics

Everyone can ask data questions through Omni's governed semantic model and context.

Omni is an AI analytics platform built on a governed semantic layer. Connect to Omni to bring the metrics, context, and permissions managed by your data team directly into Claude. Your Omni semantic model becomes Claude's knowledge of your data, enabling secure, governed, and consistent analytics workflows across your organization.

What you can do

  • Get reliable, consistent data answers: Humans and agents can query and build on a governed, collaborative foundation of logic and context about your data.
  • Increase agent efficiency: Claude reuses the metrics and joins defined in your semantic model instead of compiling every query from scratch.
  • Turn prototype dashboards into governed, shareable apps: Quickly build dashboards in Claude, then turn them into live, interactive Omni apps that you can bring back inline in Claude.
  • Rely on built-in security and content management: Every query runs with the user permissions defined in your data model, and dashboards and apps imported into Omni can be centrally managed.
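
Two of the ideas above, reusing predefined metrics and joins and running every query with the user's permissions, can be illustrated with a minimal sketch. It is not Omni's model format or API: the model structure, the table and column names, the functions compile_query and run_query, the region-based permission rule, and the sample rows are all hypothetical, and SQLite stands in for a real data warehouse.

```python
import sqlite3

# Hypothetical semantic model (not Omni's format): joins, dimensions,
# metrics, and the access column are defined once by the data team.
MODEL = {
    "from": "orders JOIN customers ON orders.customer_id = customers.id",
    "dimensions": {"region": "customers.region"},
    "metrics": {"revenue": "SUM(orders.amount)", "order_count": "COUNT(*)"},
    "access_column": "customers.region",
}


def compile_query(model, metric, dimension, allowed_values):
    """Build SQL from model definitions, limited to rows the user may see."""
    if not allowed_values:
        raise PermissionError("user has no access to this data")
    # Unknown names raise KeyError, so only governed fields can be queried.
    dim_sql = model["dimensions"][dimension]
    metric_sql = model["metrics"][metric]
    placeholders = ", ".join("?" for _ in allowed_values)
    sql = (
        f"SELECT {dim_sql}, {metric_sql} FROM {model['from']} "
        f"WHERE {model['access_column']} IN ({placeholders}) "
        f"GROUP BY {dim_sql} ORDER BY {dim_sql}"
    )
    return sql, list(allowed_values)


def run_query(db, model, metric, dimension, allowed_values):
    """Compile the request and return the result rows."""
    sql, params = compile_query(model, metric, dimension, allowed_values)
    return db.execute(sql, params).fetchall()


# Made-up sample data, for illustration only.
db = sqlite3.connect(":memory:")
db.executescript("""
    CREATE TABLE customers (id INTEGER, region TEXT);
    CREATE TABLE orders (customer_id INTEGER, amount INTEGER);
    INSERT INTO customers VALUES (1, 'EU'), (2, 'US');
    INSERT INTO orders VALUES (1, 100), (1, 50), (2, 70);
""")

# A user allowed to see only the EU region gets only EU rows.
print(run_query(db, MODEL, "revenue", "region", ["EU"]))  # [('EU', 150)]
```

In this sketch, the caller names a metric and a dimension rather than writing SQL, so every caller gets the same definition of revenue. The permission filter is added by the compile step, so it is not left to each caller to remember.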

How to link your billing in Omni Analytics

Omni Analytics supports linked billing (beta). If Anthropic bills your Claude Platform organization directly, you can link that organization in Omni Analytics. Anthropic then bills you for your Claude usage in Omni Analytics, and you can draw on an existing Anthropic commitment or pay as you go. Some credits can’t be used. Any subscription that Omni Analytics charges for is billed separately.

By purchasing, deploying, accessing, or using this product, you agree to comply with the provider’s terms of service and the terms of any applicable open source software licenses bundled with the product. Providers are responsible for their product descriptions and product content. Anthropic does not warrant that provider content is accurate, complete, or error-free.

Other products

ClickHouse Cloud

AI applications and real-time analytics, fully managed, with sub-second query performance at any scale.

Snowflake

Put accurate, governed AI to work on your enterprise data.

Factory

Factory helps enterprises continuously build and operate production software through governed autonomous engineering.