AI video agent | Powered by Claude

OpenArt

Plan and produce ads, series and brand films, from brief to final video.

OpenArt is an AI video agent platform for advertising and marketing teams, film and TV studios, and social media creators. Its agents, powered by Claude, turn a brief and the assets you already have into finished video, images and audio, with leading creative models available in one place.

What you can do

  • Produce end to end: Use Director mode to go from idea to final cut on ads, brand films, series, social content and product launch videos, keeping characters, products and brand details consistent.
  • Start fast, scale fast: Begin with ready-made presets, then turn what works into variants for new products, formats, audiences and languages.
  • Use the leading models: Access cutting-edge image, video, audio and 3D models in one workspace.
  • Roll out across your company: Manage brand assets, SSO, admin controls and shared credits in one place, with optional hands-on support from OpenArt’s creative studio.

How to link your billing in OpenArt

OpenArt supports linked billing (beta). If Anthropic bills your Claude Platform organization directly, you can link that organization in OpenArt. Anthropic then bills you for your Claude usage in OpenArt, and you can either draw on an existing Anthropic commitment or pay as you go. Some credits can’t be applied to this usage. Any subscription fee that OpenArt charges is billed separately.

By purchasing, deploying, accessing, or using this product, you agree to comply with the provider’s terms of service and the terms of any applicable open source software licenses bundled with the product. Providers are responsible for their product descriptions and product content. Anthropic does not warrant provider content is accurate, complete, or error-free.
