Agentic Cloud Infrastructure | Powered by Claude

Railway

Developers ship apps, databases, and agents to production in minutes on the all-in-one intelligent cloud.

Railway is the all-in-one intelligent cloud provider for developers. Bring your code or pick a template, and Railway builds, deploys, networks, and scales it on infrastructure that Railway runs itself. Railway handles the infrastructure so you can focus on building.

What you can do

  • Deploy anything: ship from GitHub, a local directory, a Docker image, or a one-click template, with automatic TLS.
  • Run the full stack: Postgres, MySQL, Redis, MongoDB, volumes, and S3-compatible buckets sit alongside your services on private networking.
  • Preview every change: spin up isolated environments for pull requests, staging, or experiments, each with its own variables.
  • Spin up sandboxes: create isolated, short-lived Linux VMs in seconds for agents, builds, and untrusted code.
  • Observe and scale: see logs, metrics, and deploy history in one place, then add replicas or raise CPU and memory as traffic grows.

How to link your billing in Railway

Railway supports linked billing (beta). If Anthropic bills your Claude Platform organization directly, you can link that organization in Railway. Anthropic then bills you for your Claude usage in Railway, and you can either draw on an existing Anthropic commitment or pay as you go. Some credits can’t be applied to this usage. Any subscription fee that Railway charges is billed separately.

By purchasing, deploying, accessing, or using this product, you agree to comply with the provider’s terms of service and the terms of any applicable open source software licenses bundled with the product. Providers are responsible for their product descriptions and product content. Anthropic does not warrant provider content is accurate, complete, or error-free.

Other products

Factory

Factory helps enterprises continuously build and operate production software through governed autonomous engineering.

Augment

The agent platform for engineering orgs, with expert agents at every stage of the lifecycle.

Base44

Teams within an organization can build, ship, and run their own internal apps, no developer required.