AI Router | Powered by Claude

Ramp Router

Ramp Router helps businesses build with leading AI models through one endpoint. It routes each request to a model that delivers the performance the task needs at the right cost, and it gives teams a clearer view of AI usage and spend. As models change, businesses can keep the same integration and choose the models that work best for them.

What you can do

  • Access leading models. Reach supported open and closed models through one integration instead of building a separate connection for each provider.
  • Route by task. Send requests to models that meet your performance requirements without paying for more capability than the work needs.
  • Adapt as models change. Try new supported models and update your choices without rebuilding your application.
  • Understand AI spend. See which models are being used and what that usage costs, so teams can identify opportunities to optimize.
  • Bring your provider accounts. Link eligible accounts, including your Claude Platform organization, to Ramp Router through supported connections.
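
The ideas of routing by task and tracking spend can be illustrated with a minimal sketch, assuming one simple policy: pick the cheapest model that meets a task's minimum quality score, then record the cost per model. This is not Ramp Router's API or routing logic. The `Model` and `TaskRouter` classes, the model names, the quality scores, and the flat per-request prices are all hypothetical placeholders.

```python
from collections import defaultdict
from dataclasses import dataclass


@dataclass(frozen=True)
class Model:
    """Hypothetical catalog entry; all fields are illustrative assumptions."""
    name: str
    quality: int            # assumed score from 0 to 100, higher is better
    cents_per_request: int  # assumed flat price per request


class TaskRouter:
    """Hypothetical router (not Ramp Router's API): cheapest model that qualifies."""

    def __init__(self, catalog: list[Model]) -> None:
        self.catalog = list(catalog)
        self.spend_cents: dict[str, int] = defaultdict(int)

    def route(self, min_quality: int) -> str:
        # Keep only the models that meet the task's quality requirement.
        eligible = [m for m in self.catalog if m.quality >= min_quality]
        if not eligible:
            raise LookupError(f"no model meets quality {min_quality}")
        # Choose the lowest-cost eligible model and record what it costs.
        choice = min(eligible, key=lambda m: m.cents_per_request)
        self.spend_cents[choice.name] += choice.cents_per_request
        return choice.name


# Placeholder catalog: names, scores, and prices are made up for illustration.
router = TaskRouter([
    Model("small-model", quality=60, cents_per_request=1),
    Model("medium-model", quality=80, cents_per_request=4),
    Model("large-model", quality=95, cents_per_request=15),
])

print(router.route(min_quality=50))  # small-model
print(router.route(min_quality=90))  # large-model
print(dict(router.spend_cents))      # {'small-model': 1, 'large-model': 15}
```

In this sketch, callers state a requirement rather than a model name, so adding or swapping a model changes only the catalog and not the calling code.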

How to link your billing in Ramp Router

Ramp Router supports linked billing (beta). If Anthropic bills your Claude Platform organization directly, you can link that organization in Ramp Router. Anthropic then bills you for your Claude usage in Ramp Router, and you can use an existing Anthropic commitment or pay as you go. Some credits can’t be used for this usage. Any subscription fee that Ramp Router charges is billed separately.

By purchasing, deploying, accessing, or using this product, you agree to comply with the provider’s terms of service and the terms of any applicable open source software licenses bundled with the product. Providers are responsible for their product descriptions and product content. Anthropic does not warrant provider content is accurate, complete, or error-free.
