Agentic ERP | Powered by Claude

Rillet

The agentic ERP built for humans and AI agents to run finance together.

Rillet is the agentic ERP built for Continuous Close. Traditional ERPs are designed solely for human users; Rillet is designed from the ground up for humans and AI agents to work together.

Claude connects directly to Rillet, giving AI agents the context and tools to reason, execute multi-step accounting workflows, and take action. Every answer and action is grounded in your company’s live ledger, transactions, contracts, and accounting policies, and humans stay in control.

What you can do

  • Put agents to work on your close: Have AI agents execute multi-step accounting workflows, from bank reconciliations and accruals to flux (period-over-period fluctuation) analysis, with human review and approval.
  • Get instant financial intelligence: Ask questions about revenue, cash, spend, or balances and have agents investigate using live general ledger data and source transactions.
  • Delegate recurring accounting work: Describe an accounting process in plain English and have Aura Flow execute it on schedule, with every step logged.
  • Let Claude take action: Create invoices, record payments, and amend contracts directly through Claude, within your existing permissions and controls.
  • Generate board-ready reporting: Have agents produce financial statements, investigate variances, and explain what changed and why, with every number traceable to the ledger.

How to buy Rillet

Rillet is available through Claude Marketplace. If you’re eligible, you can put a portion of your Anthropic commitment toward your purchase. Contact our team to find the right path for your organization.

By purchasing, deploying, accessing, or using this product, you agree to comply with the provider’s terms of service and the terms of any applicable open source software licenses bundled with the product. Providers are responsible for their product descriptions and product content. Anthropic does not warrant that provider content is accurate, complete, or error-free.

Other products

BlackLine Systems

Audit-ready AI for every finance and accounting process, from close to cash.

Hebbia

Make every deal and investment decision with everything your firm knows.

Rogo

Work with an analyst who already knows the deal.