Finance research platform | Powered by Claude

Rogo

Work with an analyst who already knows the deal.

Generate institutional-grade decks and financial models, research companies and markets, and work alongside a thought partner built for finance and available through Claude.

What you can do

  • Build presentations: Create pitch books, investment committee memos, confidential information memoranda (CIMs), valuation packs, industry overviews, and other client-ready materials.
  • Develop financial models: Generate discounted cash flow (DCF) and leveraged buyout (LBO) models, merger models, operating models, trading comps, transaction comps, and forecasts.
  • Research companies and industries: Analyze markets, competitive landscapes, business models, and key trends to support investment and advisory work.
  • Prepare for critical decisions: Streamline deal work, run diligence on opportunities, answer investment questions, and get up to speed before meetings.

How to buy Rogo

Rogo is available through the Claude Marketplace. If you have an existing Anthropic commitment, you can apply it toward Rogo. Contact our team to find the right path for your organization.

By purchasing, deploying, accessing, or using this product, you agree to comply with the provider’s terms of service and the terms of any applicable open source software licenses bundled with the product. Providers are responsible for their product descriptions and product content. Anthropic does not warrant that provider content is accurate, complete, or error-free.

Other products

BlackLine Systems

Audit-ready AI for every finance and accounting process, from close to cash.

Hebbia

Make every deal and investment decision with everything your firm knows.

Zocks

Automate your operational work and grow your business with AI built for financial services.