AI Code Security | Powered by Claude

Rubrik Code Guardian

Find the attack paths that matter in your code, and fix them first.

Rubrik Code Guardian is an AI code security service that helps security and engineering teams find the vulnerabilities attackers would actually exploit. It uses Claude to review a secure copy of your GitHub or Azure DevOps repositories and trace how weaknesses connect, the way an attacker would. Its findings are grounded in your own code, architecture, and security context.
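One way to picture how weaknesses connect is as a graph, where each weakness lets an attacker move from one asset to another. This is a minimal sketch using a plain breadth-first search, not a description of how Code Guardian works internally. The graph model, the asset and weakness names, and the function name are all hypothetical.

```python
from collections import deque

# Hypothetical data: each asset maps to (next asset, weakness enabling the move).
WEAKNESSES = {
    "internet": [("web_app", "unvalidated upload")],
    "web_app": [("build_server", "hard-coded token")],
    "build_server": [("customer_db", "over-broad role")],
    # No edge leads into legacy_tool, so its flaw is isolated from the internet.
    "legacy_tool": [("customer_db", "SQL injection")],
}


def shortest_attack_path(graph, entry, target):
    """Hypothetical helper: return the fewest weaknesses linking entry to target.

    Returns None when no route exists.
    """
    queue = deque([(entry, [])])
    seen = {entry}
    while queue:
        node, steps = queue.popleft()
        if node == target:
            return steps
        for next_node, weakness in graph.get(node, []):
            if next_node not in seen:  # visit each asset once, so cycles end
                seen.add(next_node)
                queue.append((next_node, steps + [weakness]))
    return None


print(shortest_attack_path(WEAKNESSES, "internet", "customer_db"))
# ['unvalidated upload', 'hard-coded token', 'over-broad role']
print(shortest_attack_path(WEAKNESSES, "internet", "legacy_tool"))
# None
```

In this toy graph, three separate weaknesses chain into a route to the database, while the flaw in the legacy tool sits on no path from the internet.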

What you can do

  • Attack path discovery: See where separate weaknesses link into a real route to your systems, instead of a long list of isolated flaws.
  • Ranked findings: Get confirmed issues scored with CVSS, so your team knows what to fix first.
  • Remediation tickets: Turn confirmed critical issues into tracked tickets, so fixes move forward without manual copying.
  • Secure scanning: Run reviews against an air-gapped copy of your code in an isolated environment that is removed when the run ends, so your live repositories stay untouched.
  • Context-aware review: Apply your own business and repository context, so results fit how your team builds and ships.
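The ranking and ticketing steps can be pictured with a minimal sketch. It uses the standard CVSS severity bands and treats "critical" as a score of 9.0 or higher. The Finding fields, function names, ticket shape, and sample scores are hypothetical and do not reflect the product's API.

```python
from dataclasses import dataclass


@dataclass(frozen=True)
class Finding:
    """Hypothetical record for one reviewed issue."""
    title: str
    cvss: float      # score from 0.0 to 10.0
    confirmed: bool


def severity(score):
    """Map a score to its qualitative CVSS band."""
    if score >= 9.0:
        return "Critical"
    if score >= 7.0:
        return "High"
    if score >= 4.0:
        return "Medium"
    if score > 0.0:
        return "Low"
    return "None"


def rank(findings):
    """Hypothetical helper: keep confirmed findings, highest score first."""
    confirmed = [f for f in findings if f.confirmed]
    return sorted(confirmed, key=lambda f: f.cvss, reverse=True)


def draft_tickets(findings):
    """Hypothetical helper: build a ticket payload per confirmed critical issue."""
    return [
        {"summary": f.title, "severity": "Critical", "cvss": f.cvss}
        for f in rank(findings)
        if severity(f.cvss) == "Critical"
    ]


# Made-up sample findings for illustration only.
SAMPLE = [
    Finding("Verbose error page", 3.1, True),
    Finding("Hard-coded token", 9.1, True),
    Finding("Possible injection", 9.8, False),
    Finding("Missing rate limit", 7.5, True),
]

for finding in rank(SAMPLE):
    print(finding.cvss, severity(finding.cvss), finding.title)
print(draft_tickets(SAMPLE))
```

Filtering on confirmation before sorting means the unconfirmed 9.8 never reaches the ranked list, so only the confirmed 9.1 becomes a ticket.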

How to buy Rubrik Code Guardian

Rubrik Code Guardian is available through the Claude Marketplace. If you have an existing Anthropic commitment, you can apply it to this purchase. Contact our team to find the right path for your organization.

By purchasing, deploying, accessing, or using this product, you agree to comply with the provider’s terms of service and the terms of any applicable open source software licenses bundled with the product. Providers are responsible for their product descriptions and product content. Anthropic does not warrant provider content is accurate, complete, or error-free.
