AI Security and Enablement Platform | Powered by Claude

Runlayer

Discover, secure, and manage AI clients across your enterprise.

Employees are running agents and connecting Model Context Protocol (MCP) servers faster than security teams can track them. Meanwhile, AI leaders have to drive adoption and prove ROI without a playbook. Runlayer gives every employee a golden path to build agents and delegate real work, with security and control built in.

What you can do

  • Runlayer Agents: Build governed agents from natural language prompts, with Runlayer suggesting the best model and harness. Give each agent connectors, skills, and subagents, run it on a schedule or an event trigger, and turn it on in Slack with one click.
  • Skills and Connectors: Give employees and agents approved access to a catalog of skills and 200+ MCP servers, so they can take on real work in the business systems they already use.
  • Shadow AI Discovery: Continuously detect unsanctioned AI use, down to individual MCP servers and tool calls, with full user attribution.
  • MCP & LLM Gateway: Route all MCP and LLM traffic through one gateway, with per-connector permissions and human approval for potentially destructive tool calls.
  • Runtime Security: Protect your business from prompt injection and from rogue agent behavior such as credential and PII exposure, data exfiltration, and intent drift.
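
The gateway idea in the list above (per-connector permissions and human approval for potentially destructive tool calls) can be sketched as a small policy check. This is a minimal illustration, not Runlayer's implementation or API: every class, field, connector, tool, and user name in it is hypothetical, and so is the deny-by-default rule.

```python
# Hypothetical sketch: none of these names come from Runlayer's product or API.
from dataclasses import dataclass, field
from enum import Enum
from typing import Dict, FrozenSet, List, Optional, Tuple


class Decision(Enum):
    ALLOW = "allow"
    REQUIRE_APPROVAL = "require_approval"
    DENY = "deny"


@dataclass(frozen=True)
class ConnectorPolicy:
    """Permissions for one connector (assumed policy shape)."""
    allowed_users: FrozenSet[str]
    allowed_tools: FrozenSet[str]
    destructive_tools: FrozenSet[str] = frozenset()


@dataclass(frozen=True)
class ToolCall:
    user: str
    connector: str
    tool: str


@dataclass
class Gateway:
    policies: Dict[str, ConnectorPolicy]
    audit_log: List[Tuple[ToolCall, Decision]] = field(default_factory=list)

    def evaluate(self, call: ToolCall, approved_by: Optional[str] = None) -> Decision:
        policy = self.policies.get(call.connector)
        if (
            policy is None  # assumption: unknown connectors are denied
            or call.user not in policy.allowed_users
            or call.tool not in policy.allowed_tools
        ):
            decision = Decision.DENY
        elif call.tool in policy.destructive_tools and approved_by is None:
            # Permitted but destructive: hold the call until a human approves it.
            decision = Decision.REQUIRE_APPROVAL
        else:
            decision = Decision.ALLOW
        # Log every call with its user, including denied ones.
        self.audit_log.append((call, decision))
        return decision


# Hypothetical policy: one user, one connector, one destructive tool.
gateway = Gateway({
    "crm": ConnectorPolicy(
        allowed_users=frozenset({"alice"}),
        allowed_tools=frozenset({"read_record", "delete_record"}),
        destructive_tools=frozenset({"delete_record"}),
    )
})

print(gateway.evaluate(ToolCall("alice", "crm", "read_record")).value)    # allow
print(gateway.evaluate(ToolCall("alice", "crm", "delete_record")).value)  # require_approval
print(gateway.evaluate(ToolCall("alice", "unlisted", "export")).value)    # deny
```

In this sketch, permissions are checked before approval, so an approver can release a held call but cannot grant access the policy never allowed.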

How to link your billing in Runlayer

Runlayer supports linked billing (beta). If Anthropic bills your Claude Platform organization directly, you can link that organization in Runlayer. Anthropic then bills you for your Claude usage in Runlayer, and you can use an existing Anthropic commitment or pay as you go. Some credits can’t be used. Any subscription that Runlayer charges for is billed separately.

By purchasing, deploying, accessing, or using this product, you agree to comply with the provider’s terms of service and the terms of any applicable open source software licenses bundled with the product. Providers are responsible for their product descriptions and product content. Anthropic does not warrant provider content is accurate, complete, or error-free.
