Creative AI platform | Powered by Claude

Runway

Generate, edit and scale any video or image you want with Runway Agent.

Runway Creative is an AI platform for generating and editing video, images and audio, used by more than 65 million creators. At its center is Runway Agent, powered by Claude, which turns a brief into a plan, builds the assets and assembles the finished piece, all from your own footage, product shots and brand assets.

What you can do

  • Create from a brief: Describe your product and audience. Runway Agent finds the angle, then builds ads, product videos and social posts sized for every placement.
  • Edit by asking: Want a punchier opening, a different voiceover or a new look? Tell Runway Agent and it revises the piece.
  • The right model for every task: Runway Agent picks the best image, video or audio model for each job, from Runway and other leading labs, so you don’t have to.
  • Scale what works: Runway Agent turns a winning ad into new hooks, formats and languages for every channel.
  • Finish what you start in Claude: Export animations from Claude Motion to Runway to add generated footage, voiceover and music.

How to buy Runway

Runway is available through the Claude Marketplace. If you have an existing Anthropic commitment, you can apply it to your Runway purchase. Contact our team to find the right path for your organization.

By purchasing, deploying, accessing, or using this product, you agree to comply with the provider’s terms of service and the terms of any applicable open source software licenses bundled with the product. Providers are responsible for their product descriptions and product content. Anthropic does not warrant provider content is accurate, complete, or error-free.
