AI-Native Service Management | Powered by Claude
Serval
Resolve employee requests automatically with AI agents built for IT and enterprise service teams.
Serval is the AI-native service management platform that automates employee requests, onboarding and offboarding, just-in-time access, and more. Admins describe what they need in plain language, and Catalyst, Serval’s AI agent powered by Claude, builds the workflow. The help desk agent then resolves requests in Slack or Microsoft Teams, using only workflows that admins have approved and published.
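The approve-and-publish rule can be pictured with a minimal sketch, assuming each workflow is either a draft or published and the agent may run only published ones. WorkflowRegistry, its methods, and the password_reset workflow are hypothetical names for illustration, not Serval’s API.

```python
from enum import Enum


class Status(Enum):
    DRAFT = "draft"
    PUBLISHED = "published"


class WorkflowRegistry:
    """Hypothetical model of the publish gate; not Serval's API."""

    def __init__(self):
        self._workflows = {}  # name -> (status, callable)

    def add_draft(self, name, action):
        # New workflows start as drafts.
        self._workflows[name] = (Status.DRAFT, action)

    def publish(self, name):
        # Stands in for an admin's review and approval.
        _, action = self._workflows[name]
        self._workflows[name] = (Status.PUBLISHED, action)

    def run(self, name, request):
        # Drafts and unknown names are both refused.
        status, action = self._workflows.get(name, (None, None))
        if status is not Status.PUBLISHED:
            raise PermissionError(f"workflow {name!r} is not published")
        return action(request)


registry = WorkflowRegistry()
registry.add_draft("password_reset", lambda user: f"reset sent to {user}")
registry.publish("password_reset")
result = registry.run("password_reset", "alex")
```

In this sketch the check sits in the registry rather than in the agent, so an unreviewed draft cannot run regardless of what the agent asks for.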
What you can do
- Build workflows in plain language. Describe an automation, and Catalyst drafts the code-based workflow for you to review and publish.
- Resolve requests where employees work. Handle password resets, MFA resets, and access requests in chat, without a human in the queue.
- Fix problems before they become tickets. Background agents find issues in your environment, trace root causes, and draft remediations.
- Automate access and employee lifecycle. Run just-in-time access, onboarding, and offboarding through deterministic, auditable workflows.
- Replace or extend your IT service management (ITSM) system. Manage requests, incidents, problems, changes, and assets in Serval, or sync bidirectionally with your existing system.
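The just-in-time access item in this list can be illustrated with a small sketch, assuming a grant is time-limited and every grant and revocation is logged. JitAccess, its methods, the log format, and the sample users and resource are hypothetical, not Serval’s implementation.

```python
from datetime import datetime, timedelta, timezone


class JitAccess:
    """Hypothetical time-limited access with an audit trail."""

    def __init__(self):
        self._grants = {}    # (user, resource) -> expiry time
        self.audit_log = []  # (time, event, user, resource, actor)

    def grant(self, user, resource, approver, now, duration):
        # Record the expiry and who approved the grant.
        self._grants[(user, resource)] = now + duration
        self.audit_log.append((now, "grant", user, resource, approver))

    def has_access(self, user, resource, now):
        expires = self._grants.get((user, resource))
        return expires is not None and now < expires

    def revoke_expired(self, now):
        # sorted() returns a new list, so deleting entries here is safe
        # and revocations are logged in a fixed order.
        for key, expires in sorted(self._grants.items()):
            if expires <= now:
                del self._grants[key]
                self.audit_log.append((now, "revoke", *key, "system"))


start = datetime(2025, 1, 1, 9, 0, tzinfo=timezone.utc)
access = JitAccess()
access.grant("alex", "billing-db", "sam", start, timedelta(hours=2))
during = access.has_access("alex", "billing-db", start + timedelta(hours=1))
access.revoke_expired(start + timedelta(hours=3))
after = access.has_access("alex", "billing-db", start + timedelta(hours=3))
```

Passing the current time in as an argument keeps this sketch deterministic: the same inputs always produce the same access decisions and the same audit log.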
How to buy Serval
Serval is available through Claude Marketplace. If you’re eligible, you can put a portion of your Anthropic commitment toward your purchase. Contact our team to find the right path for your organization.
By purchasing, deploying, accessing, or using this product, you agree to comply with the provider’s terms of service and the terms of any applicable open source software licenses bundled with the product. Providers are responsible for their product descriptions and product content. Anthropic does not warrant that provider content is accurate, complete, or error-free.



