AI Data Cloud | Powered by Claude

Snowflake

Put accurate, governed AI to work on your enterprise data.

Snowflake is a data and AI platform that developers, analysts, and business teams use to build AI applications, automate workflows, and answer questions from data. Claude powers Snowflake CoCo, Snowflake CoWork, and Cortex Agents, giving each of these teams AI tools purpose-built for their governed enterprise data. Everything runs in Snowflake, where data, context, and security policies already live.

What you can do

  • AI-assisted development: Write, debug, and deploy data pipelines and applications with Snowflake CoCo, a schema-aware coding assistant built for your Snowflake environment.
  • Natural language analytics: Ask business questions in plain English and get accurate answers from your governed data with Snowflake CoWork. Every response is grounded in Snowflake's semantic layer.
  • AI agent automation: Build and deploy Cortex Agents to automate multi-step data workflows, from preparation to analysis. Agents run on governed data with observability and spend controls.
  • Custom AI applications: Use Snowflake's inference API to add Claude to your own applications and workflows. Your data stays in Snowflake and your existing access controls apply automatically.

How to buy Snowflake

Snowflake is available through the Claude Marketplace. If you have an existing Anthropic commitment, you can apply it toward this purchase. Contact our team to find the right path for your organization.

By purchasing, deploying, accessing, or using this product, you agree to comply with the provider’s terms of service and the terms of any applicable open source software licenses bundled with the product. Providers are responsible for their product descriptions and product content. Anthropic does not warrant provider content is accurate, complete, or error-free.
