Endpoint Security and Management | Powered by Claude

Tanium Cloud

Real-time visibility and control across every endpoint

Tanium gives IT and security operators accurate, real-time visibility into every endpoint and machine-speed control over it, at any scale. Tanium Atlas, the AI-powered intelligence layer, puts that power in one operator’s hands. Using natural-language prompts, that operator can control millions of devices in seconds and act across endpoint management, exposure management, and security operations, with the data, guidance, and reach that once took an entire team.

What you can do

  • Get a real-time view of your entire endpoint estate in seconds.
  • Autonomously find and fix vulnerabilities, misconfigurations, and missing patches on one platform shared by IT operations and security.
  • Feed real-time endpoint data to any AI agent, workflow, or frontier security model through open APIs and the Model Context Protocol (MCP).
  • Integrate with and extend the Microsoft security stack: surface Tanium data and skills in Microsoft Security Copilot, stream endpoint telemetry to Microsoft Sentinel, enrich Microsoft Defender XDR, and feed device posture to Microsoft Entra ID Conditional Access.
  • Support Microsoft Intune co-management for unified, real-time device management across your estate.
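
To make the MCP item in the list above concrete, here is a minimal sketch of how an AI agent could request endpoint data from an MCP server. MCP messages use JSON-RPC 2.0, and a client invokes a tool with the "tools/call" method. The tool name "query_endpoints", its "missing_patch" argument, the patch identifier, the helper functions, and the sample reply are all hypothetical; they are not Tanium’s API. Transport, session initialization, and authentication are omitted.

```python
import json
from itertools import count

# JSON-RPC requests need an id so each reply can be matched to its request.
_request_ids = count(1)


def build_tool_call(tool_name, arguments):
    """Hypothetical helper: build an MCP "tools/call" request as a dict."""
    return {
        "jsonrpc": "2.0",
        "id": next(_request_ids),
        "method": "tools/call",
        "params": {"name": tool_name, "arguments": arguments},
    }


def extract_text(response):
    """Hypothetical helper: return the text items of a tool result, or raise."""
    # Protocol-level failure, reported as a JSON-RPC error object.
    if "error" in response:
        raise RuntimeError(response["error"]["message"])
    result = response["result"]
    texts = [
        item["text"]
        for item in result.get("content", [])
        if item.get("type") == "text"
    ]
    # Tool-level failure, reported inside the result via "isError".
    if result.get("isError"):
        raise RuntimeError(" ".join(texts))
    return texts


# Assumption: tool name, argument, and patch id are placeholders, not Tanium's.
request = build_tool_call("query_endpoints", {"missing_patch": "EXAMPLE-PATCH"})
print(json.dumps(request))

# Mock reply standing in for a server response; the host names are made up.
sample_response = {
    "jsonrpc": "2.0",
    "id": request["id"],
    "result": {
        "content": [{"type": "text", "text": "host-a, host-b"}],
        "isError": False,
    },
}
print(extract_text(sample_response))
```

In practice, a client would first call "tools/list" to discover the tool names and argument schemas a server actually exposes, rather than hard-coding them.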

How to buy Tanium Cloud

Tanium Cloud is available through the Claude Marketplace. If you have an existing Anthropic commitment, you can apply it to this purchase. Contact our team to find the right path for your organization.

By purchasing, deploying, accessing, or using this product, you agree to comply with the provider’s terms of service and the terms of any applicable open source software licenses bundled with the product. Providers are responsible for their product descriptions and product content. Anthropic does not warrant provider content is accurate, complete, or error-free.
