AI-powered Exposure Management | Powered by Claude

Tenable Hexa AI

Automate complex security workflows and transform exposure intelligence into continuous action.

Tenable Hexa AI is the agentic AI engine of the Tenable One Exposure Management Platform. It orchestrates an autonomous fleet of AI agents to deliver always-on defense and drive operational ROI. Use Hexa AI to coordinate complex workflows at machine speed, eliminate manual drudgery, and scale operations before attackers can exploit security gaps. Powered by Claude, Hexa AI runs its agents on a schedule, automatically handling daily vulnerability triage, health checks, and routine tasks without waiting on human action.

What you can do

  • Always-on risk reduction: Set autonomous routines to execute critical exposure management tasks, so you stay ahead of threats even when your team is offline.
  • Apply frontier AI reasoning: Use Claude Mythos to reason adversarially over your vulnerability scan data and discover vulnerability chains that are viable in your environment, each with evidence and a fix to break it.
  • Complete manual tasks with machine speed: Eliminate friction-heavy manual work and execute routine operations like asset tagging and dashboard creation in seconds.
  • Buy only what you need: Add Tenable Hexa AI capacity in 1M-token packs, starting at 10M tokens a month.

How to buy Tenable Hexa AI

Tenable Hexa AI is available through Claude Marketplace. If you’re eligible, you can put a portion of your Anthropic commitment toward your purchase. Contact our team to find the right path for your organization.

By purchasing, deploying, accessing, or using this product, you agree to comply with the provider’s terms of service and the terms of any applicable open source software licenses bundled with the product. Providers are responsible for their product descriptions and product content. Anthropic does not warrant that provider content is accurate, complete, or error-free.
