AI Enterprise Transformation | Powered by Claude

Tessera AI

De-risk end-to-end enterprise transformation with one AI platform that maps your entire digital estate.

Most ERP and data transformations stall because no one fully understands the systems being changed. Tessera’s AI agents map the code, configuration and data across your whole estate, then plan and execute migration work that usually takes large teams years. For IT leaders, Tessera compresses modernization timelines while reducing risk to core operations.

What you can do

  • See your whole estate: One living map covers code, configuration, master data and transactions across SAP, Oracle, Workday and more.
  • Know what to change: Agentic process mining shows where processes break and proposes a redesign instead of just producing a report.
  • Move data without surprises: Mapping, cleansing and validation are automated, with governance and audit trails built in.
  • Keep the business running: Agents remediate custom code and integrations so mission-critical functions survive the cutover.
  • Bring your own playbook: Your templates and best practices guide every agent, in an instance isolated to your company.

How to link your billing in Tessera AI

Tessera AI supports linked billing (beta). If Anthropic bills your Claude Platform organization directly, you can link that organization in Tessera AI. Anthropic then bills you for your Claude usage in Tessera AI, and you can either draw on an existing Anthropic commitment or pay as you go. Some credits can’t be applied to this usage. Any subscription fee Tessera AI charges is billed separately.

By purchasing, deploying, accessing, or using this product, you agree to comply with the provider’s terms of service and the terms of any applicable open source software licenses bundled with the product. Providers are responsible for their product descriptions and product content. Anthropic does not warrant that provider content is accurate, complete, or error-free.

Other products

Datadog Agent Observability

Ship and run production-grade AI agents with confidence across your entire app stack.

Netlify Enterprise

Build your apps with Claude, then bring them to life on Netlify, a unified, secure platform for building and deploying apps.

Ramp Router

Ramp Router helps businesses build with leading AI models through one endpoint.