Enterprise AI platform | Powered by Claude

Tines 3B

Build, deploy, and operationalize AI software securely, with enterprise-wide visibility and control.

Tines 3B is the complete environment for enterprise AI, giving teams across the organization a secure way to build, deploy, and operationalize software. Claude powers intelligent applications, agents, and workflows, while Tines provides the infrastructure and controls that IT and Security teams need to support them at scale. Teams can put AI to work across their business systems, data, and organizational knowledge.

What you can do

  • Build with AI: Use Claude to turn ideas into useful applications, agents, and workflows without assembling and managing the underlying infrastructure.
  • Put AI to work across your business: Connect Claude to the systems and data your teams rely on to investigate threats, process requests, prepare reports, and more.
  • Maintain visibility and control: Give IT and Security teams centralized oversight of credentials, execution, usage, and costs without limiting who can build.
  • Keep software running reliably: Investigate failures with execution history and use Autofix and Autotune to propose repairs and improvements for review.
  • Deploy with confidence: Run software with isolated execution and secure credential handling, and keep proposed changes separate from production until they’re reviewed and approved.
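
The review step in the last two items (changes are proposed first and reach production only after approval) can be pictured as a simple approval gate. This is a minimal sketch of that general pattern, not the Tines 3B API or its implementation. The names ReviewGate, Proposal, propose, approve, and deploy, along with the workflow name, version labels, and reviewer, are all hypothetical.

```python
from dataclasses import dataclass, field
from typing import Dict, List, Optional


@dataclass
class Proposal:
    """Hypothetical proposed change, such as a suggested repair."""
    target: str
    new_version: str
    approved_by: Optional[str] = None  # Stays None until a reviewer signs off.


@dataclass
class ReviewGate:
    """Hypothetical gate (not a Tines 3B API) between proposals and production."""
    production: Dict[str, str]
    pending: List[Proposal] = field(default_factory=list)

    def propose(self, target: str, new_version: str) -> Proposal:
        # Queue the change without touching production.
        proposal = Proposal(target, new_version)
        self.pending.append(proposal)
        return proposal

    def approve(self, proposal: Proposal, reviewer: str) -> None:
        # Record the reviewer; production is still unchanged.
        proposal.approved_by = reviewer

    def deploy(self, proposal: Proposal) -> None:
        # The only method that writes to production, and only after approval.
        if proposal.approved_by is None:
            raise PermissionError("proposal has not been approved")
        self.pending.remove(proposal)
        self.production[proposal.target] = proposal.new_version


# Illustrative values only: the workflow, versions, and reviewer are assumptions.
gate = ReviewGate(production={"triage-workflow": "v1"})
fix = gate.propose("triage-workflow", "v2")
version_before_review = gate.production["triage-workflow"]  # still "v1"
gate.approve(fix, reviewer="security-lead")
gate.deploy(fix)
version_after_deploy = gate.production["triage-workflow"]  # now "v2"
```

In this sketch anyone can call propose, but production changes only through deploy, so the approval check lives in one place.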

How to link your billing in Tines 3B

Tines 3B supports linked billing (beta). If Anthropic bills your Claude Platform organization directly, you can link that organization in Tines 3B. Anthropic then bills you for your Claude usage in Tines 3B, and you can draw on an existing Anthropic commitment or pay as you go. Some credits can’t be applied to this usage. Any Tines 3B subscription fee is billed separately.

By purchasing, deploying, accessing, or using this product, you agree to comply with the provider’s terms of service and the terms of any applicable open source software licenses bundled with the product. Providers are responsible for their product descriptions and product content. Anthropic does not warrant that provider content is accurate, complete, or error-free.
