Agentic Infrastructure | Powered by Claude

Vercel

Deploy AI agents, apps, and websites in seconds with security and governance.

Vercel frees you to ship what's next, with agentic infrastructure for every AI agent, app, and website. It's built for everyone, from a person with an idea to a professional developer. You build with Claude, and Vercel handles the rest: deployment, security, governance, and global delivery.

What you can do

  • Build and run eve agents: eve is the open source framework for building frontier agents in plain English and TypeScript. Run the command "npx skills add vercel/eve" to start building agents with Claude, then ship them to production in seconds with Vercel.
  • Plug Vercel primitives into Claude: Vercel Sandbox gives you the confidence to run Claude-generated code quickly and securely. Vercel AI Gateway gives you one API key to access hundreds of models, including Fable, Opus, and Sonnet, with automatic failover and no extra fees.
  • Govern and secure apps created with Claude: Vercel Passport automatically gates every app behind your identity provider (IdP). Vercel Connect mints short-lived, scoped tokens for your app that map back to each user’s permissions, so users never access systems or data they shouldn’t.
  • Turn an idea into a beautiful app: Go from a prompt, screenshot, or Figma file to a working Next.js web app with v0. Continue building with either v0 or Claude. Once deployed, every app is served milliseconds away from its users by Vercel CDN and automatically secured by Vercel Firewall.
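
To illustrate what automatic failover means for a model gateway, here is a minimal sketch, assuming a simple ordered-fallback strategy: try each provider in turn and return the first success. It is not the Vercel AI Gateway API or its routing logic; Provider, Completion, completeWithFailover, and both stub providers are hypothetical names.

```typescript
// Hypothetical types and names for illustration only, not the AI Gateway API.
type Provider = {
  name: string;
  complete: (prompt: string) => Promise<string>;
};

type Completion = { provider: string; text: string };

// Assumed strategy: ordered fallback. The first provider that succeeds wins.
async function completeWithFailover(
  providers: Provider[],
  prompt: string,
): Promise<Completion> {
  const failures: string[] = [];
  for (const provider of providers) {
    try {
      const text = await provider.complete(prompt);
      return { provider: provider.name, text };
    } catch (err) {
      // Record the failure and move on to the next provider.
      failures.push(`${provider.name}: ${String(err)}`);
    }
  }
  throw new Error(`All providers failed: ${failures.join("; ")}`);
}

// Hypothetical stub that always fails, standing in for an unavailable provider.
const primary: Provider = {
  name: "primary",
  complete: async () => {
    throw new Error("overloaded");
  },
};

// Hypothetical stub that echoes the prompt, standing in for a healthy provider.
const backup: Provider = {
  name: "backup",
  complete: async (prompt) => `echo: ${prompt}`,
};

completeWithFailover([primary, backup], "hello").then((result) => {
  console.log(result.provider); // prints "backup"
});
```

In this pattern the caller makes one request and sees an error only when every provider has failed.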
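
To show how a short-lived, scoped token can map back to a user's permissions, here is a minimal sketch, assuming the token carries only the intersection of the scopes an app requests and the scopes the user holds. It is not the Vercel Connect API; ScopedToken, mintToken, isAllowed, the scope strings, and the five-minute lifetime are all hypothetical, and token signing is omitted.

```typescript
// Hypothetical types and names for illustration only, not the Vercel Connect API.
type ScopedToken = {
  userId: string;
  scopes: string[];
  expiresAt: number; // milliseconds since the Unix epoch
};

// Assumed lifetime: five minutes.
const TOKEN_TTL_MS = 5 * 60 * 1000;

// Grant only the requested scopes that the user already holds.
function mintToken(
  userId: string,
  userPermissions: string[],
  requestedScopes: string[],
  now: number,
): ScopedToken {
  const scopes = requestedScopes.filter((s) => userPermissions.includes(s));
  return { userId, scopes, expiresAt: now + TOKEN_TTL_MS };
}

// Allow an action only if the token is unexpired and carries the scope.
function isAllowed(token: ScopedToken, scope: string, now: number): boolean {
  return now < token.expiresAt && token.scopes.includes(scope);
}

// Hypothetical user and scopes: the app asks for more than the user holds.
const issuedAt = Date.now();
const token = mintToken(
  "user-1",
  ["crm:read"],
  ["crm:read", "billing:write"],
  issuedAt,
);

console.log(isAllowed(token, "crm:read", issuedAt)); // true
console.log(isAllowed(token, "billing:write", issuedAt)); // false
console.log(isAllowed(token, "crm:read", issuedAt + TOKEN_TTL_MS)); // false
```

Intersecting scopes at mint time keeps the app from exceeding the user's own access, and the short lifetime limits how long a leaked token stays useful.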

How to buy Vercel

Vercel is available through the Claude Marketplace. If you have an existing Anthropic commitment, you can apply it here. Contact our team to find the right path for your organization.

By purchasing, deploying, accessing, or using this product, you agree to comply with the provider’s terms of service and the terms of any applicable open source software licenses bundled with the product. Providers are responsible for their product descriptions and product content. Anthropic does not warrant provider content is accurate, complete, or error-free.

Related products

Factory

Factory helps enterprises continuously build and operate production software through governed autonomous engineering.

Augment

The agent platform for engineering orgs, with expert agents on every stage of the lifecycle.

Base44

Teams in organizations can build, ship, and run their own internal apps, no developer required.