Agentic Infrastructure | Powered by Claude

Warp

Warp helps engineering teams build self-improving cloud software factories with open, flexible infrastructure.

Warp is an open platform for building and running cloud software factories. Teams define factories as code, use any model or agent harness, and connect their existing tools. Built-in evals, benchmarks, and self-improvement features help teams automate development, measure performance, and improve results over time. Warp’s coding agent harness is also available through its AI-native terminal and Agent CLI.

What you can do

  • Build software factories: Orchestrate specialized agents to automate engineering workflows, from issue triage and implementation to code review and verification.
  • Customize your infrastructure: Define factories as code, use any model or harness, and connect your existing tools and environments.
  • Benchmark and evaluate agents: Test agents on your own tasks, compare models and harnesses, and measure cost, quality, and performance.
  • Continuously improve: Use built-in scorers, observability, and self-improvement agents to refine your factory with every run.
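
To make the benchmarking capability concrete, here is a minimal sketch of comparing model and harness pairs on cost, quality, and performance. It does not use Warp’s API. The Run record, the summarize and rank helpers, the ranking rule, and the sample model names and numbers are all hypothetical. It assumes quality is a pass/fail result and performance is wall-clock time.

```python
from collections import defaultdict
from dataclasses import dataclass
from statistics import mean


# Assumption: a hypothetical record of one agent run on one task.
@dataclass(frozen=True)
class Run:
    model: str
    harness: str
    passed: bool      # quality, assumed to be a pass/fail verdict from a scorer
    cost_usd: float   # cost of the run
    seconds: float    # performance, assumed to be wall-clock time


def summarize(runs):
    """Hypothetical helper: average each metric per (model, harness) pair."""
    groups = defaultdict(list)
    for run in runs:
        groups[(run.model, run.harness)].append(run)
    return {
        pair: {
            "pass_rate": mean(1.0 if r.passed else 0.0 for r in group),
            "mean_cost_usd": mean(r.cost_usd for r in group),
            "mean_seconds": mean(r.seconds for r in group),
        }
        for pair, group in groups.items()
    }


def rank(summary):
    """Assumed rule: highest pass rate first, ties broken by lower cost."""
    return sorted(
        summary,
        key=lambda pair: (-summary[pair]["pass_rate"], summary[pair]["mean_cost_usd"]),
    )


# Made-up sample values for illustration only, not real benchmark results.
runs = [
    Run("model-a", "harness-x", True, 0.50, 40.0),
    Run("model-a", "harness-x", False, 0.25, 20.0),
    Run("model-b", "harness-x", True, 1.00, 60.0),
    Run("model-b", "harness-x", True, 2.00, 80.0),
]
summary = summarize(runs)
print(rank(summary))  # [('model-b', 'harness-x'), ('model-a', 'harness-x')]
```

Keeping the summary separate from the ranking rule lets a team change its priorities, such as favoring cost over pass rate, without rerunning any tasks.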

How to link your billing in Warp

Warp supports linked billing (beta). If Anthropic bills your Claude Platform organization directly, you can link that organization in Warp. Anthropic then bills you for your Claude usage in Warp, and you can use an existing Anthropic commitment or pay as you go. Some credits can’t be used with linked billing. Any subscription that Warp charges for is billed separately.

By purchasing, deploying, accessing, or using this product, you agree to comply with the provider’s terms of service and the terms of any applicable open source software licenses bundled with the product. Providers are responsible for their product descriptions and product content. Anthropic does not warrant that provider content is accurate, complete, or error-free.

Other products

Factory

Factory helps enterprises continuously build and operate production software through governed autonomous engineering.

Augment

The agent platform for engineering organizations, with expert agents at every stage of the lifecycle.

Base44

Base44 lets teams build, ship, and run their own internal apps, no developer required.