Agentic Web Marketing Platform | Powered by Claude

Webflow

Build, manage, and optimize digital experiences and high-performing websites with built-in tools for marketers, designers, developers, and AI agents.

Webflow lets marketers, designers, and developers build high-performing websites. Claude connects to Webflow’s Model Context Protocol (MCP) server, so you can build, manage, and optimize sites with context, control, and governance.

What you can do

  • Launch website experiences faster: Build, manage, and optimize web experiences with flexible visual development tools, plus an MCP server that lets Claude work directly in your Webflow site.
  • Manage content with Claude: Create, edit, and publish CMS content in bulk across locales.
  • Drive conversion: Use built-in analytics, conversion optimization, and Answer Engine Optimization (AEO) visibility to identify which pages to fix and turn more visitors into leads.
  • Reach new markets: Localize design, translation, and SEO in one workflow, so regional launches go live without rebuilding each site.
  • Build confidently with agent controls: Set up roles, approvals, page branches, and staging, so updates from humans and agents stay on-brand and every change is traceable in the audit log.

How to buy Webflow

Webflow is available through the Claude Marketplace. If you have an existing Anthropic commitment, you can apply it toward your Webflow purchase. Contact our team to find the right path for your organization.

By purchasing, deploying, accessing, or using this product, you agree to comply with the provider’s terms of service and the terms of any applicable open source software licenses bundled with the product. Providers are responsible for their product descriptions and product content. Anthropic does not warrant that provider content is accurate, complete, or error-free.
