AI Platform for Financial Services | Powered by Claude

Zocks

Automate your operational work and grow your business with AI built for financial services.

Zocks is the AI assistant for financial advisors, trusted by 5,000+ firms.

Zocks turns what clients tell advisors into a single client profile the whole firm can act on, then puts that profile to work: it finds growth opportunities and service gaps across the book, flags life events for outreach, and automatically keeps CRMs, plans, and follow-ups current. It reads from and writes back to the tools your firm already runs, and it includes the controls and reporting needed to deploy it across the organization.

What you can do

  • Grow organically from the book you already have: Find every client across the firm who received business sale proceeds this quarter and has had no review since, or who mentioned a friend going through a liquidity event, then hand each office a list to act on.
  • Catch life events before clients leave: Client Signals detects inheritances, job changes, and retirements in every conversation and flags them for outreach, so no household goes quiet without someone noticing.
  • Make every advisor as productive as your best: Zocks preps the advisor, takes detailed notes, updates your systems, and drafts the follow-up. The administrative work disappears for the whole firm, not just for early adopters.
  • See how clients are being served: Conversation intelligence shows which topics come up, how clients feel, and where service is thin across every office and advisor. It also gives you the evidence to coach the rest of the team to your top advisors’ standard.
  • Build on it: Connect Zocks client intelligence to your internal tools and AI agents, and build your own workflows on the same client data your advisors use every day.
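
To make the growth search in the first item concrete, here is a minimal sketch of how a firm's own workflow might express it, assuming the client data is already available as plain records. `ClientRecord`, its fields, the helper functions, calendar-year quarters, and the sample clients are all hypothetical. They are not the Zocks API or data model, and the sketch does not describe how Zocks runs this search.

```python
from collections import defaultdict
from dataclasses import dataclass
from datetime import date
from typing import Optional


# Hypothetical record shape, assumed for illustration; not the Zocks schema.
@dataclass(frozen=True)
class ClientRecord:
    name: str
    office: str
    sale_proceeds_on: Optional[date] = None   # date business sale proceeds arrived
    last_review_on: Optional[date] = None     # date of the most recent review
    mentioned_friend_liquidity: bool = False  # a friend's liquidity event came up


def quarter_start(day: date) -> date:
    """First day of the quarter containing `day` (assumes calendar quarters)."""
    return date(day.year, 3 * ((day.month - 1) // 3) + 1, 1)


def needs_outreach(client: ClientRecord, today: date) -> bool:
    """True if the client matches either condition of the search."""
    if client.mentioned_friend_liquidity:
        return True
    sale = client.sale_proceeds_on
    if sale is None or not quarter_start(today) <= sale <= today:
        return False  # no sale proceeds so far this quarter
    # Assumption: a review on or after the sale date counts as a review since.
    return client.last_review_on is None or client.last_review_on < sale


def lists_by_office(clients, today: date) -> dict:
    """Group the names of matching clients into one list per office."""
    lists = defaultdict(list)
    for client in clients:
        if needs_outreach(client, today):
            lists[client.office].append(client.name)
    return dict(lists)


# Made-up sample data.
clients = [
    ClientRecord("Client A", "North", date(2025, 4, 10), date(2025, 2, 3)),
    ClientRecord("Client B", "North", date(2025, 4, 15), date(2025, 5, 1)),
    ClientRecord("Client C", "South", mentioned_friend_liquidity=True),
    ClientRecord("Client D", "South", date(2025, 3, 28)),
]

outreach = lists_by_office(clients, date(2025, 5, 20))
print(outreach)  # {'North': ['Client A'], 'South': ['Client C']}
```

In this sample, Client B drops out because a review followed the sale, and Client D drops out because the sale fell in the previous quarter.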

How to buy Zocks

Zocks is available through the Claude Marketplace. If you have an existing Anthropic commitment, you can apply it toward Zocks. Contact our team to find the right path for your organization.

By purchasing, deploying, accessing, or using this product, you agree to comply with the provider’s terms of service and the terms of any applicable open source software licenses bundled with the product. Providers are responsible for their product descriptions and product content. Anthropic does not warrant that provider content is accurate, complete, or error-free.
