AI enterprise search | Powered by Claude

Zoom Agentic Search

Grounded answers from your conversations and enterprise knowledge, right within Claude.

Zoom Agentic Search for Claude gives you grounded, permission-aware responses built on Zoom’s unified context layer. Instead of analyzing raw transcripts or chaining multiple tools together, you can ask questions directly in Claude and get a synthesized response that draws on your latest meeting summaries, work conversations, documents, and connected data sources.

What you can do

  • Ask in plain language: Pose a question in your own words and get a synthesized response drawn from your meetings, notes, chat threads, and documents.
  • Surface what’s buried: Find decisions, action items, and other work context hidden deep in meetings, chats, and documents.
  • Search across sources: Search your Zoom conversations and connected data sources in one place.
  • Permission-aware by design: Retrieval respects your existing permissions, and admin controls are included.
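
The last two capabilities, searching across sources and respecting permissions, can be pictured with a minimal sketch. It assumes each record carries a list of users allowed to read it, and it uses simple keyword overlap as a stand-in for ranking. Every name here (Record, readers, search) and the sample data are hypothetical and do not describe Zoom’s API or implementation.

```python
from dataclasses import dataclass


@dataclass(frozen=True)
class Record:
    """Hypothetical unit of content from a meeting, chat, or document."""
    source: str
    text: str
    readers: frozenset  # assumption: the users allowed to see this record


def search(records, user, query, limit=5):
    """Hypothetical helper: return the best matches the user may read."""
    terms = set(query.lower().split())
    # Apply permissions first, so restricted records are never ranked.
    visible = [r for r in records if user in r.readers]
    # Assumption: score by the number of shared words (a ranking stand-in).
    scored = [(len(terms & set(r.text.lower().split())), r) for r in visible]
    matches = [pair for pair in scored if pair[0] > 0]
    matches.sort(key=lambda pair: pair[0], reverse=True)
    return [record for _, record in matches[:limit]]


# Illustrative sample data spanning three source types.
records = [
    Record("meeting", "launch date moved to friday", frozenset({"ana", "ben"})),
    Record("chat", "launch checklist owner is ben", frozenset({"ana", "ben"})),
    Record("document", "launch budget draft", frozenset({"ana"})),
]

print([r.source for r in search(records, "ben", "launch date")])
# ['meeting', 'chat']
```

In this sketch the permission check runs before ranking, so content a user cannot read never becomes context for the synthesized answer.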

How to buy Zoom Agentic Search

Zoom Agentic Search is available through the Claude Marketplace. If you have an existing Anthropic commitment, you can apply it toward this purchase. Contact our team to find the right path for your organization.

By purchasing, deploying, accessing, or using this product, you agree to comply with the provider’s terms of service and the terms of any applicable open source software licenses bundled with the product. Providers are responsible for their product descriptions and product content. Anthropic does not warrant that provider content is accurate, complete, or error-free.
